# Changelog

## 0.2.194

### New Features

- **`wait_for_background_agents` option**: When enabled, `receive_response()` keeps reading after a `ResultMessage` while background subagents are still running and yields their results as they finish. Without it, background work started by Claude could be silently lost on `disconnect()`. The SDK now also logs a warning when it has to stop a CLI that is still running (#1620)
- **`ask_when_auto_mode_cannot_check` option**: In auto permission mode, when the CLI cannot reach the safety check, tool calls that need it are refused. With this option on, those calls go to `can_use_tool` instead, with `context.auto_mode_unchecked` set to `True`, so a person can decide. Off by default (#1626)
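
A minimal sketch of how a callback might route unchecked calls to a person. `can_use_tool` and `auto_mode_unchecked` come from the entry above; `ToolPermissionContext`, `PermissionResultAllow`, and `PermissionResultDeny` are the SDK's own types, and `ask_person` is a placeholder for your own approval prompt.

```python
import asyncio

from claude_agent_sdk.types import (
    PermissionResultAllow,
    PermissionResultDeny,
    ToolPermissionContext,
)


async def ask_person(tool_name: str) -> bool:
    """Hypothetical approval prompt; this fake reviewer approves only Read."""
    return tool_name == "Read"


async def can_use_tool(
    tool_name: str, input_data: dict, context: ToolPermissionContext
) -> PermissionResultAllow | PermissionResultDeny:
    if context.auto_mode_unchecked:
        # The safety check was unreachable, so a person makes the call.
        if await ask_person(tool_name):
            return PermissionResultAllow(updated_input=input_data)
        return PermissionResultDeny(message="Not approved by the reviewer")
    # Example policy: refuse anything else that reaches the callback.
    return PermissionResultDeny(message="Refused by the example policy")


decision = asyncio.run(
    can_use_tool("Read", {}, ToolPermissionContext(auto_mode_unchecked=True))
)
```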

### Bug Fixes

- **Fixed `ClosedResourceError` on disconnect during message loop**: Calling `disconnect()` while a `receive_response()` or `receive_messages()` loop is handling a message no longer raises `anyio.ClosedResourceError`. The loop now ends cleanly in every case (#1635)

### Internal/Other Changes

- Updated bundled Claude CLI from 2.1.345 to 2.1.347

## 0.2.178

### Internal/Other Changes

- Updated bundled Claude CLI to version 2.1.318

## 0.2.177

### New Features

- **`on_failure` option for `HookMatcher`**: Control what happens when a hook callback fails. Set `on_failure="block"` to block the action when a callback raises, returns `None`, or returns a value the CLI rejects. Defaults to `"continue"` (treat failure as no decision). Requires a CLI version that supports this option; connecting to an older CLI with `on_failure="block"` raises `CLIConnectionError` (#1460)
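
The two modes can be sketched as follows. `run_hook` is a hypothetical helper that covers a callback that raises or returns `None`.

```python
from typing import Any, Callable


def run_hook(
    callback: Callable[[dict], Any], payload: dict, on_failure: str = "continue"
) -> dict:
    """Hypothetical helper showing how on_failure could be applied."""
    try:
        output = callback(payload)
    except Exception:
        output = None  # A raising callback is handled like one that returns None.
    if output is None:
        return {"decision": "block"} if on_failure == "block" else {}
    return output


def broken_hook(payload: dict) -> dict:
    raise RuntimeError("policy service unavailable")


fail_open = run_hook(broken_hook, {})  # {}
fail_closed = run_hook(broken_hook, {}, on_failure="block")  # {"decision": "block"}
```

In other words, `"continue"` fails open and `"block"` fails closed, which matters most for hooks that enforce a policy.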

### Internal/Other Changes

- Updated bundled Claude CLI to version 2.1.317
- Tests: shell-dependent e2e tests now accept either the `Bash` or the `PowerShell` tool, fixing intermittent failures on Windows (#1467)

## 0.2.176

### Internal/Other Changes

- Updated bundled Claude CLI to version 2.1.316

## 0.2.175

### Internal/Other Changes

- Updated bundled Claude CLI to version 2.1.314
- CI: raised PyPI project size limit guard from 50 GiB to 150 GiB to match the new quota granted by PyPI (#1455)

## 0.2.174

### Internal/Other Changes

- Updated bundled Claude CLI to version 2.1.310

## 0.2.173

### Internal/Other Changes

- Updated bundled Claude CLI to version 2.1.309

## 0.2.172

### Internal/Other Changes

- Updated bundled Claude CLI to version 2.1.308

## 0.2.171

### Internal/Other Changes

- Updated bundled Claude CLI to version 2.1.307

## 0.2.170

### Bug Fixes

- **Fixed parallel tool calls missing from session messages**: `get_session_messages` and `get_session_messages_from_store` now return every tool call and result from turns that ran tools in parallel. Previously only one branch of the forked transcript was followed, dropping some calls and results (#1422)
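
A small sketch of why following one branch loses data, assuming the transcript is a tree of entries linked to their parent. The `id`/`parent` fields, both helpers, and the depth-first walk are hypothetical and are not meant to mirror the SDK's reader.

```python
from collections import defaultdict

# Hypothetical transcript: one turn forks into two parallel tool calls.
entries = [
    {"id": "turn", "parent": None},
    {"id": "call_a", "parent": "turn"},
    {"id": "call_b", "parent": "turn"},
    {"id": "result_a", "parent": "call_a"},
    {"id": "result_b", "parent": "call_b"},
]


def single_branch(entries: list[dict], leaf: str) -> list[str]:
    """Walk parent links up from one leaf; sibling branches are never visited."""
    parents = {entry["id"]: entry["parent"] for entry in entries}
    chain, node = [], leaf
    while node is not None:
        chain.append(node)
        node = parents[node]
    return chain[::-1]


def all_branches(entries: list[dict], root: str) -> list[str]:
    """Depth-first walk down from the root, visiting every child."""
    children = defaultdict(list)
    for entry in entries:
        children[entry["parent"]].append(entry["id"])
    order, stack = [], [root]
    while stack:
        node = stack.pop()
        order.append(node)
        # Reversed so children are popped in file order.
        stack.extend(reversed(children[node]))
    return order


partial = single_branch(entries, "result_b")  # misses call_a and result_a
complete = all_branches(entries, "turn")
```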

### Internal/Other Changes

- Updated bundled Claude CLI to version 2.1.306
- CI: release uploads to PyPI now use trusted publishing (GitHub OIDC) instead of a long-lived API token (#1418)

## 0.2.169

### Documentation

- Clarified that `include_hook_events` does not suppress `SessionStart` and `Setup` hook events, which the CLI emits regardless of the setting (#1336)

### Internal/Other Changes

- Updated bundled Claude CLI to version 2.1.305
- CI: hash-pinned the release build tools (`build`, `twine`, `wheel`, `hatchling`) so a tampered or unexpected download stops the job (#1415)

## 0.2.168

### Internal/Other Changes

- Updated bundled Claude CLI to version 2.1.301

## 0.2.167

### Internal/Other Changes

- Updated bundled Claude CLI to version 2.1.300

## 0.2.166

### New Features

- **Hook-specific output types**: Added typed output classes and missing input fields for hooks, giving hook implementations precise type information instead of untyped dicts (#1331)
- **`SystemInitData` TypedDict**: The init system message payload is now fully typed via `SystemInitData`, along with the nested types `SystemInitMcpServer`, `SystemInitPlugin`, and `SystemInitPluginError` and the `FastModeState`/`FastModeDisabledReason` literals. Use `cast(SystemInitData, msg.data)` to access typed fields such as `capabilities`, `model`, and `mcp_servers` (#1332)
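
A sketch of the `cast` pattern for the init payload, using a reduced local `SystemInitData` with a single field. The field's type and the sample payload are assumptions; real code would import the type from the SDK and pass `msg.data`.

```python
from typing import Any, TypedDict, cast


class SystemInitData(TypedDict):
    """Reduced stand-in (assumption) for the SDK type."""

    model: str


# Hypothetical payload in place of msg.data.
data: dict[str, Any] = {"model": "example-model"}

# cast() only informs the type checker; it returns the same object unvalidated.
init = cast(SystemInitData, data)
model = init["model"]  # Type checkers see str instead of Any.
```

Because `cast` performs no runtime check, a missing key still raises `KeyError` on access.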

### Bug Fixes

- **Fixed `SandboxSettings.ignoreViolations` type**: Changed from a `TypedDict` with `file`/`network` keys to `dict[str, list[str]]` to match the CLI's actual schema, which maps a command-pattern substring to a list of violation-text substrings. With the old type, `"file"` and `"network"` were interpreted as command patterns, and strict type checkers rejected the correct `{"*": [...]}` shape (#1380)
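
A rough sketch of how such a map could be matched, showing why the old keys misfired. `is_ignored`, the sample strings, and treating `"*"` as "every command" are assumptions; the CLI does the real matching.

```python
def is_ignored(command: str, violation: str, rules: dict[str, list[str]]) -> bool:
    """Hypothetical matcher for an ignoreViolations-style map."""
    for pattern, substrings in rules.items():
        # Assumption: "*" matches any command; other keys are plain substrings.
        if pattern == "*" or pattern in command:
            if any(text in violation for text in substrings):
                return True
    return False


violation = "write denied: /tmp/cache/data"

# Old shape: "file" is read as a command pattern, which "make build" does not contain.
old_shape = is_ignored("make build", violation, {"file": ["/tmp/cache"]})  # False
new_shape = is_ignored("make build", violation, {"*": ["/tmp/cache"]})  # True
```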

### Internal/Other Changes

- Updated bundled Claude CLI to version 2.1.299

## 0.2.165

### Internal/Other Changes

- Updated bundled Claude CLI to version 2.1.294
- CI: alert Slack when a release is blocked or fails (#1368)

## 0.2.164

### Internal/Other Changes

- Updated bundled Claude CLI to version 2.1.292
- CI: hardened the GitHub Actions workflows that call Claude with an egress-firewall runner, a network allow list, auto permission mode, and a check workflow that enforces them (#1329)
- CI: raised PyPI per-file limit guard to 250 MiB to match the updated project limit (#1366)
- Tests: fixed thinking-deltas e2e test for CLI 2.1.287+ by using explicit thinking display options (#1367)

## 0.2.163

### Internal/Other Changes

- Updated bundled Claude CLI to version 2.1.286
- CI: pinned the model for issue triage to fix failures caused by the CLI's new default model (#1328)

## 0.2.162

### Internal/Other Changes

- Updated bundled Claude CLI to version 2.1.285

## 0.2.161

### Internal/Other Changes

- Updated bundled Claude CLI to version 2.1.284

## 0.2.160

### Bug Fixes

- **Fixed follow-up turns failing after background subagents**: When `query()` was used with hooks, `can_use_tool`, or SDK MCP servers, stdin was closed too early if a subagent finished just before the turn's result arrived. Follow-up turns then failed with "Stream closed" and the model reported the tool as refused. The SDK now listens for the CLI's `session_state_changed` messages and keeps stdin open until the CLI reports `idle`, matching the TypeScript SDK's behavior. A wait ceiling (configurable via `CLAUDE_CODE_PRINT_BG_WAIT_CEILING_MS`, default 10 minutes) prevents indefinite hangs. With older CLIs that emit no state events, the SDK falls back to closing stdin at the first result (#1190, #1279)
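
A minimal `asyncio` sketch of waiting for `idle` under a ceiling. The queue of state strings, the `"running"` state, and both function names are assumptions; only the `idle` state, the environment variable, and the 10-minute default come from the entry above.

```python
import asyncio
import os

# 10 minutes = 600,000 ms; converted to seconds for asyncio.
CEILING_S = int(os.environ.get("CLAUDE_CODE_PRINT_BG_WAIT_CEILING_MS", 600_000)) / 1000


async def wait_until_idle(states: asyncio.Queue, ceiling_s: float) -> bool:
    """Hypothetical helper: True if idle was seen, False if the ceiling expired."""

    async def consume() -> None:
        while (await states.get()) != "idle":
            pass  # Still busy, so stdin would stay open.

    try:
        await asyncio.wait_for(consume(), timeout=ceiling_s)
    except asyncio.TimeoutError:
        return False
    return True


async def replay(reported: list[str], ceiling_s: float) -> bool:
    """Feed a fixed list of states through the waiter."""
    states: asyncio.Queue = asyncio.Queue()
    for state in reported:
        states.put_nowait(state)
    return await wait_until_idle(states, ceiling_s)


reached_idle = asyncio.run(replay(["running", "idle"], CEILING_S))
```

The caller would close stdin in either case; the ceiling only bounds how long it waits.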

### Documentation

- Aligned docstrings with the code and fixed docstring formatting (#1293)

### Internal/Other Changes

- Updated bundled Claude CLI to version 2.1.283
- CI: skip wheels over PyPI's per-file limit instead of failing the release (#1309)

## 0.2.159

### Internal/Other Changes

- Updated bundled Claude CLI to version 2.1.281
- Pinned default model for e2e tests to `claude-opus-5` to work around CI failures with the CLI's new default model (#1287)

## 0.2.158

### New Features

- **`verbatim_prompts` option**: Added `ClaudeAgentOptions.verbatim_prompts` (default `False`). When `True`, user messages are delivered to the CLI exactly as written, with no `@path` file expansion and no slash-command dispatch. This prevents untrusted text inlined into prompts from triggering unintended file reads or command execution. Works with `query()`, `ClaudeSDKClient.connect()`, and `ClaudeSDKClient.query()` for both string and async-iterable prompts. Requires CLI 2.1.248+; a warning is logged on older CLIs (#1269)
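
Since an older CLI only produces a warning, an application that relies on this option for safety may want its own hard check. A sketch, assuming the CLI version is available as a plain `major.minor.patch` string; `require_verbatim_support` is hypothetical.

```python
MIN_VERBATIM_CLI = (2, 1, 248)


def require_verbatim_support(cli_version: str) -> None:
    """Hypothetical guard; assumes a purely numeric dotted version string."""
    # Compare integer tuples: as strings, "2.1.99" would sort after "2.1.248".
    parsed = tuple(int(part) for part in cli_version.split("."))
    if parsed < MIN_VERBATIM_CLI:
        raise RuntimeError(f"CLI {cli_version} does not support verbatim_prompts")


require_verbatim_support("2.1.280")  # Returns without raising.
```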

### Internal/Other Changes

- Updated bundled Claude CLI to version 2.1.280
- CI: recompressed wheels and raised the PyPI pre-flight threshold (#1283)

## 0.2.156

### Internal/Other Changes

- Updated bundled Claude CLI to version 2.1.276

## 0.2.155

### Internal/Other Changes

- Updated bundled Claude CLI to version 2.1.275

## 0.2.154

### Internal/Other Changes

- Updated bundled Claude CLI to version 2.1.274

## 0.2.153

### New Features

- **`snapshot` option for system prompts**: Added a `snapshot` field to `SystemPromptPreset` and a new `SystemPromptCustom` TypedDict. When `snapshot` is `True`, the session keeps the system prompt recorded on its first request, improving prompt-caching behavior across resumed sessions. When `False`, the prompt is rebuilt on every request, which is useful for iterating on `append` text. Requires CLI 2.1.257+ (#1268)

### Internal/Other Changes

- Updated bundled Claude CLI to version 2.1.273

## 0.2.152

### Internal/Other Changes

- Updated bundled Claude CLI to version 2.1.259

## 0.2.151

### Internal/Other Changes

- Updated bundled Claude CLI to version 2.1.258

## 0.2.150

### Internal/Other Changes

- Updated bundled Claude CLI to version 2.1.257

## 0.2.149

### Internal/Other Changes

- Updated bundled Claude CLI to version 2.1.252

## 0.2.148

### Internal/Other Changes

- Updated bundled Claude CLI to version 2.1.251

## 0.2.147

### Internal/Other Changes

- Updated bundled Claude CLI to version 2.1.250

## 0.2.146

### Internal/Other Changes

- Updated bundled Claude CLI to version 2.1.248

## 0.2.145

### Internal/Other Changes

- Updated bundled Claude CLI to version 2.1.247

## 0.2.144

### Internal/Other Changes

- Updated bundled Claude CLI to version 2.1.246

## 0.2.143

### Internal/Other Changes

- Updated bundled Claude CLI to version 2.1.238

## 0.2.142

### Internal/Other Changes

- Updated bundled Claude CLI to version 2.1.237

## 0.2.141

### Internal/Other Changes

- Updated bundled Claude CLI to version 2.1.236

## 0.2.140

### New Features

- **MCP 2.x support for in-process SDK MCP servers**: The SDK now supports `mcp` 2.x alongside 1.x (dependency widened to `mcp>=1.23.0,<3.0.0`). In-process servers are served over `mcp`'s own in-memory transport instead of hand-rolled JSON-RPC dispatch, so hand-built `mcp.server.Server` instances now work at full fidelity: resources, prompts, and all result content types reach the CLI verbatim. Tool cancellation on interrupt is supported on `mcp` 2.x. `claude_agent_sdk.ToolAnnotations` accepts both camelCase and snake_case hint names on every `mcp` version (#1218)
- **`forward_subagent_text` option**: New `forward_subagent_text` boolean on `ClaudeAgentOptions` forwards a subagent's text and thinking blocks as messages in the stream, so consumers can render the full nested transcript. Matches the TypeScript SDK's `forwardSubagentText` (#1206)
- **`ResultError` exception with structured error payload**: When the CLI exits after a terminal error result, the SDK now raises `ResultError` (a subclass of `ProcessError`) instead of a bare "exit code 1" error. It carries `subtype`, `errors`, `result`, `api_error_status`, `terminal_reason`, `session_id`, and the raw `data` dict, so callers can branch on the failure reason without string matching. New exported type: `ResultError` (#1205)
- **`can_use_tool` callback support for `query()` and string prompts**: The `can_use_tool` permission callback now works with `query()` and string prompts (not just `ClaudeSDKClient`), and stdin is kept open so the CLI can send permission requests over the control protocol (#1204)
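
A sketch of branching on `ResultError` fields. `classify` with its retry policy is hypothetical.

```python
from typing import Callable

from claude_agent_sdk import ProcessError, ResultError


def classify(run: Callable[[], None]) -> str:
    """Hypothetical policy that maps a failure to a next step."""
    try:
        run()
    except ResultError as error:  # Subclass first, or ProcessError would catch it.
        if error.api_error_status in (429, 500, 529):
            return "retry"
        if error.terminal_reason == "max_turns":
            return "raise_turn_limit"
        return "report"
    except ProcessError:
        return "process_failed"
    return "ok"
```

Existing `except ProcessError` handlers keep working because `ResultError` is a subclass.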

### Bug Fixes

- **Recovered `parent_tool_use_id` when reading subagent transcripts**: `get_subagent_messages()` and `get_subagent_messages_from_store()` now recover the `parent_tool_use_id` from the subagent's metadata, linking each subagent's messages to the Agent `tool_use` block in the parent session. `SessionMessage` also gains a `parent_agent_id` field holding the spawning agent's ID (#1207)

### Internal/Other Changes

- Updated bundled Claude CLI to version 2.1.235

## 0.2.139

### Internal/Other Changes

- Updated bundled Claude CLI to version 2.1.233

## 0.2.138

### Internal/Other Changes

- Updated bundled Claude CLI to version 2.1.232

## 0.2.137

### New Features

- **`ConversationResetMessage` for conversation reset events**: The SDK now surfaces the CLI's `conversation_reset` frame as a `ConversationResetMessage` dataclass, letting applications detect when a `/clear` or other transcript-discarding flow resets the conversation mid-session. Includes `new_conversation_id`, `uuid`, and `session_id` fields. This widens the `Message` union, so code that matches exhaustively with `assert_never` will need updating (#1196)
- **Message origin on `UserMessage` and `ResultMessage`**: A new `origin: MessageOrigin | None` field on `UserMessage` and `ResultMessage` surfaces why a turn was initiated, distinguishing application-submitted prompts (`"human"`) from background-task notifications, scheduled triggers, peer messages, and other session-injected turns. New exported types: `MessageOrigin`, `MessageOriginKind`, `TaskNotificationOriginSubkind` (#1199)
- **`resume_session_at` / `resume_drops_turn` options for truncating resume**: `ClaudeAgentOptions` now supports `resume_session_at` (fork a session at an earlier transcript entry) and `resume_drops_turn` (validate that only entries from a specific turn are discarded). Together they let an application rewind to just before the last prompt without silently dropping unobserved messages (#1198)
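
A sketch of the update that the wider `Message` union calls for, using a two-member union of stand-in dataclasses. The field types, `describe`, and the local `assert_never` (in place of `typing.assert_never`, available from Python 3.11) are assumptions.

```python
from dataclasses import dataclass
from typing import NoReturn, Union


@dataclass
class ResultMessage:
    """Reduced stand-in (assumption) for the SDK dataclass."""

    session_id: str


@dataclass
class ConversationResetMessage:
    """Stand-in; field names are from the entry, str types are assumed."""

    new_conversation_id: str
    uuid: str
    session_id: str


Message = Union[ResultMessage, ConversationResetMessage]


def assert_never(value: NoReturn) -> NoReturn:
    raise AssertionError(f"unhandled message: {value!r}")


def describe(message: Message) -> str:
    if isinstance(message, ResultMessage):
        return "result"
    # Without this branch, a type checker flags the assert_never call.
    if isinstance(message, ConversationResetMessage):
        return f"reset to {message.new_conversation_id}"
    assert_never(message)


summary = describe(ConversationResetMessage("conv-2", "u-1", "s-1"))  # "reset to conv-2"
```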

### Bug Fixes

- **Seed `settings.json` into temp config dir on `SessionStore` resume**: Resuming from a `SessionStore` now copies `settings.json` and `cowork_settings.json` into the temporary config directory, preserving `apiKeyHelper` auth, user hooks, env vars, and permissions. Previously, hosts authenticating solely via `apiKeyHelper` would fail with "Not logged in" on resume (#1197)
- **Improved error messages for failed resume**: When the CLI rejects a resume (e.g. nonexistent session or `resume_drops_turn` guard failure), pending control requests like `initialize()` now receive the actual error text instead of a generic "Command failed with exit code 1" (#1198)

### Internal/Other Changes

- Updated bundled Claude CLI to version 2.1.229

## 0.2.136

### Internal/Other Changes

- Updated bundled Claude CLI to version 2.1.228

## 0.2.135

### Internal/Other Changes

- Updated bundled Claude CLI to version 2.1.227

## 0.2.134

### Internal/Other Changes

- Updated bundled Claude CLI to version 2.1.226

## 0.2.133

### Internal/Other Changes

- Updated bundled Claude CLI to version 2.1.225

## 0.2.132

### Internal/Other Changes

- Updated bundled Claude CLI to version 2.1.224

## 0.2.131

### Internal/Other Changes

- Updated bundled Claude CLI to version 2.1.223

## 0.2.130

### Internal/Other Changes

- Updated bundled Claude CLI to version 2.1.222

## 0.2.129

### Breaking Changes

- **Skill name validation in `ClaudeAgentOptions.skills`**: Skill names containing parentheses, commas, control characters, wildcards (`*`, `:*`), leading `/`, surrounding whitespace, or surrogate code points now raise `ValueError` at connect time. `skills=["plugin:*"]` and `skills=["*"]` should be replaced with `skills="all"` or a `Skill(...)` rule in `allowed_tools`. Names with leading whitespace or `/` previously built rules that could never match (silently disabling the skill) and now raise explicitly (#1145)
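
A sketch of these rules for checking names ahead of connect time. `validate_skill_name` is hypothetical, and reading the wildcard rule as "equal to `*` or ending in `:*`" is an assumption; the SDK's own check may differ in detail.

```python
import unicodedata


def validate_skill_name(name: str) -> str:
    """Hypothetical re-creation of the listed rules; returns the name if valid."""
    if name != name.strip():
        raise ValueError(f"surrounding whitespace: {name!r}")
    if name.startswith("/"):
        raise ValueError(f"leading slash: {name!r}")
    # Assumption: these two forms are the rejected wildcards.
    if name == "*" or name.endswith(":*"):
        raise ValueError(f"wildcard: {name!r}")
    for char in name:
        # Cc is the control-character category, Cs the surrogate category.
        if char in "()," or unicodedata.category(char) in ("Cc", "Cs"):
            raise ValueError(f"forbidden character: {name!r}")
    return name


accepted = validate_skill_name("plugin:review")  # Hypothetical skill name.
```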

### Bug Fixes

- **Validated skill names to prevent `--allowedTools` injection**: Skill names from `ClaudeAgentOptions(skills=[...])` were passed unchecked into the CLI's `--allowedTools` value, which splits on commas and spaces. A crafted name could inject extra permission rules. The transport now validates each name and rejects delimiter-carrying or malformed values (#1145)

### Internal/Other Changes

- Updated bundled Claude CLI to version 2.1.221

## 0.2.128

### Internal/Other Changes

- Updated bundled Claude CLI to version 2.1.220

## 0.2.127

### Bug Fixes

- **Fixed premature stdin closure when background tasks are in flight**: `query()` no longer closes stdin on the first `result` frame when background tasks (e.g. `run_in_background: true` subagents) are still running. Previously, closing stdin too early caused SDK MCP tool calls from background tasks to fail with `"Stream closed"` and silently bypassed `PreToolUse` hooks. Stdin now stays open until all in-flight tasks complete and the final result frame arrives (#1103)
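
The closing rule can be sketched as a scan over frames. The `(kind, task_id)` tuples and `close_index` are the example's own simplifications for illustration.

```python
from typing import Optional


def close_index(frames: list[tuple[str, Optional[str]]]) -> Optional[int]:
    """Hypothetical: index of the frame after which stdin may be closed."""
    in_flight: set[Optional[str]] = set()
    for index, (kind, task_id) in enumerate(frames):
        if kind == "task_started":
            in_flight.add(task_id)
        elif kind == "task_notification":
            in_flight.discard(task_id)
        elif kind == "result" and not in_flight:
            return index  # First result seen with no task still running.
    return None  # Not yet safe to close.


frames = [
    ("task_started", "t1"),
    ("result", None),  # The old behavior closed stdin here.
    ("task_notification", "t1"),
    ("result", None),
]
close_at = close_index(frames)  # 3
```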

### Internal/Other Changes

- Updated bundled Claude CLI to version 2.1.219

## 0.2.126

### New Features

- **`terminal_reason` on `ResultMessage`**: `ResultMessage.terminal_reason` now surfaces why the query loop ended (`"completed"`, `"max_turns"`, `"aborted_streaming"`, `"aborted_tools"`, etc.). A value of `"aborted_streaming"` or `"aborted_tools"` means the turn was cancelled via `ClaudeSDKClient.interrupt()`. Mirrors the TypeScript SDK's `SDKResultMessage.terminal_reason` (#1142)
- **Typed `model_usage` on `ResultMessage`**: `ResultMessage.model_usage` is now typed as `dict[str, ModelUsage]` instead of `dict[str, Any]`, with a new `ModelUsage` TypedDict that mirrors the TypeScript SDK's shape. Includes optional `canonicalModel` and `provider` fields for stable model identification across provider-specific aliases (#1143)
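
A sketch of consuming both fields: detecting an interrupt and totaling usage across aliases. The helpers and the alias names are placeholders; plain dicts stand in for `ModelUsage`.

```python
from collections import Counter
from typing import Optional

INTERRUPTED = {"aborted_streaming", "aborted_tools"}


def was_interrupted(terminal_reason: Optional[str]) -> bool:
    """True when the turn was cancelled via interrupt()."""
    return terminal_reason in INTERRUPTED


def tokens_by_model(model_usage: dict[str, dict]) -> dict[str, int]:
    """Hypothetical roll-up of outputTokens per model."""
    totals: Counter = Counter()
    for alias, usage in model_usage.items():
        # canonicalModel is optional, so fall back to the provider-specific key.
        totals[usage.get("canonicalModel", alias)] += usage["outputTokens"]
    return dict(totals)


totals = tokens_by_model(
    {
        "alias-a": {"canonicalModel": "model-x", "outputTokens": 10},
        "alias-b": {"canonicalModel": "model-x", "outputTokens": 5},
        "model-y": {"outputTokens": 2},
    }
)  # {"model-x": 15, "model-y": 2}
```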

### Internal/Other Changes

- Updated bundled Claude CLI to version 2.1.218

## 0.2.125

### Internal/Other Changes

- Updated bundled Claude CLI to version 2.1.217

## 0.2.124

### Bug Fixes

- **Refused batch script CLI spawning on Windows**: Blocked spawning `.bat`/`.cmd` CLI scripts (including npm's `claude.cmd` shim) on Windows to prevent command injection via cmd.exe metacharacter re-parsing (BatBadBut / CVE-2024-27980 class). Windows users relying on the npm shim should switch to the native installer, an explicit `claude.exe` path, or a platform wheel that bundles the CLI (#1127)
- **Windows cmd.exe metacharacter rejection**: `resume` and `session_id` values containing cmd.exe metacharacters (`& | < > ^ % ! "`) or newlines now raise `ValueError` on Windows, preventing injection even if a cmd.exe hop is reintroduced. POSIX behavior is unchanged (#1127)
- **Dash-prefixed `extra_args` value binding**: `extra_args` now uses `--flag=value` form when the value starts with `-`, preventing a dash-leading value from being misinterpreted as a separate CLI flag (#1127)
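
A sketch of the metacharacter check and the `extra_args` binding rule. Both function names, the explicit `is_windows` parameter, and the sample flag are hypothetical.

```python
# The listed cmd.exe metacharacters plus newline characters.
CMD_UNSAFE = set('&|<>^%!"\r\n')


def check_value(option: str, value: str, is_windows: bool) -> str:
    """Hypothetical guard: reject unsafe values on Windows, pass through on POSIX."""
    if is_windows and CMD_UNSAFE.intersection(value):
        raise ValueError(f"{option} contains cmd.exe metacharacters: {value!r}")
    return value


def extra_arg_tokens(flag: str, value: str) -> list[str]:
    """Hypothetical argv builder for one extra_args entry."""
    if value.startswith("-"):
        # A single token keeps the value bound to its flag.
        return [f"--{flag}={value}"]
    return [f"--{flag}", value]


tokens = extra_arg_tokens("example-flag", "-1")  # ["--example-flag=-1"]
```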

### Internal/Other Changes

- Updated bundled Claude CLI to version 2.1.216

## 0.2.123

### Internal/Other Changes

- Updated bundled Claude CLI to version 2.1.215

## 0.2.122

### Internal/Other Changes

- Updated bundled Claude CLI to version 2.1.214

## 0.2.121

### Bug Fixes

- **Fixed argv flag injection via `resume` and `session_id` options**: `--resume` and `--session-id` are now passed as single `=`-joined argv tokens (e.g. `--resume=<value>`) so that a dash-prefixed value is never misinterpreted as an independent CLI flag (#1123)
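
To see why the `=` form matters, here is a sketch that swaps in Python's `argparse` for the CLI's own parser. Modeling `--resume` as taking an optional value is an assumption, and `--other-flag` is hypothetical.

```python
import argparse

parser = argparse.ArgumentParser()
parser.add_argument("--resume", nargs="?")  # Assumption: the value is optional.
parser.add_argument("--other-flag", action="store_true")  # Hypothetical flag.

untrusted = "--other-flag"

# Two tokens: the value is parsed as an independent flag and gets switched on.
split = parser.parse_args(["--resume", untrusted])

# One token: the value stays bound to --resume.
joined = parser.parse_args([f"--resume={untrusted}"])
```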

### Internal/Other Changes

- **Hardened build scripts against command injection via `CLAUDE_CLI_VERSION`**: Added version validation (`_cli_version_validation.py`) and eliminated shell interpolation in `download_cli.py` and `update_cli_version.py` so that a malformed version string cannot inject shell or Python code during builds (#1117)
- CI now lints and typechecks `scripts/` alongside `src/` and `tests/`
- CI CLI install steps now fail properly when `curl` errors (added `shell: bash` for `pipefail`)
- Updated bundled Claude CLI to version 2.1.212

## 0.2.120

### Internal/Other Changes

- Updated bundled Claude CLI to version 2.1.211

## 0.2.119

### Internal/Other Changes

- Updated bundled Claude CLI to version 2.1.210

## 0.2.118

### Internal/Other Changes

- Updated bundled Claude CLI to version 2.1.209

## 0.2.117

### Bug Fixes

- **Escaped untrusted fields in Slack issue notification workflow**: Fixed the Slack notification workflow to properly escape issue titles and usernames using `jq` instead of bash substitution, preventing malformed JSON payloads and mrkdwn injection from specially crafted issue titles (#1116)

### Internal/Other Changes

- Updated bundled Claude CLI to version 2.1.208

## 0.2.116

### Internal/Other Changes

- Updated bundled Claude CLI to version 2.1.207
- Fixed CI workspace trust so Claude Code honors project-scoped permission grants in checkout directories (#1085)

## 0.2.115

### Internal/Other Changes

- Updated bundled Claude CLI to version 2.1.206

## 0.2.114

### Internal/Other Changes

- Updated bundled Claude CLI to version 2.1.205

## 0.2.113

### Internal/Other Changes

- Updated bundled Claude CLI to version 2.1.204

## 0.2.112

### Internal/Other Changes

- Updated bundled Claude CLI to version 2.1.203

## 0.2.111

### Bug Fixes

- **Zombie CLI subprocess prevention**: Shielded subprocess cleanup from asyncio cancellation so `SIGTERM`/`SIGKILL` teardown always runs, preventing orphaned `claude` child processes when the parent task is cancelled (#1082)
- **Silent whitespace loss on large NDJSON lines**: Fixed the NDJSON parser silently dropping whitespace when a single line exceeded the 64 KiB stream buffer, which could corrupt tool output or assistant message content (#1083)
- **`TypeError` on non-dict message content**: Fixed an uncaught `TypeError` when the CLI emits a message whose `content` field is a plain string or other non-dict value instead of the expected list of content blocks (#1058)
- **`can_use_tool` shadowed by `allowed_tools`**: Added a runtime warning when a `can_use_tool` callback is registered alongside `allowed_tools` or `bypassPermissions`, a combination that silently prevents the callback from ever firing (#1081)

### Internal/Other Changes

- Updated bundled Claude CLI to version 2.1.202
- Fixed e2e stderr test flakiness by running the query from a clean working directory (#1084)

## 0.2.110

### Internal/Other Changes

- Updated bundled Claude CLI to version 2.1.191

## 0.2.109

### Internal/Other Changes

- Updated bundled Claude CLI to version 2.1.190

## 0.2.108

### Internal/Other Changes

- Updated bundled Claude CLI to version 2.1.187

## 0.2.107

### Internal/Other Changes

- Updated bundled Claude CLI to version 2.1.186

## 0.2.106

### Internal/Other Changes

- Updated bundled Claude CLI to version 2.1.185

## 0.2.105

### Internal/Other Changes

- Updated bundled Claude CLI to version 2.1.183

## 0.2.104

### Internal/Other Changes

- Updated bundled Claude CLI to version 2.1.181

## 0.2.103

### Internal/Other Changes

- Updated bundled Claude CLI to version 2.1.179

## 0.2.102

### Internal/Other Changes

- Updated bundled Claude CLI to version 2.1.178

## 0.2.101

### Bug Fixes

- **Typed `task_updated` lifecycle events**: Exposed terminal `system/task_updated` events as typed `TaskUpdatedMessage` with `task_id`, `patch`, `status`, `session_id`, and `uuid` fields. Consumers tracking active background tasks no longer hang when a task finishes via a `task_updated` message without a corresponding `TaskNotificationMessage`. Added `TaskUpdatedStatus` type and `TERMINAL_TASK_STATUSES` frozenset for reliable active-task bookkeeping (#1016)
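
A sketch of active-task bookkeeping driven by `task_updated` events. `apply_update` is a hypothetical helper.

```python
from claude_agent_sdk import TERMINAL_TASK_STATUSES, TaskUpdatedMessage


def apply_update(active: set[str], message: TaskUpdatedMessage) -> None:
    """Hypothetical helper: drop a task once it reports a terminal status."""
    if message.status in TERMINAL_TASK_STATUSES:
        # discard() is safe if a notification already removed the task.
        active.discard(message.task_id)
```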

### Internal/Other Changes

- Updated bundled Claude CLI to version 2.1.177

## 0.2.100

### Internal/Other Changes

- Updated bundled Claude CLI to version 2.1.176

## 0.2.99

### Internal/Other Changes

- Updated bundled Claude CLI to version 2.1.175

## 0.2.98

### Internal/Other Changes

- Updated bundled Claude CLI to version 2.1.174

## 0.2.97

### Internal/Other Changes

- Updated bundled Claude CLI to version 2.1.173

## 0.2.96

### Bug Fixes

- Pinned the `mcp` dependency below 2.0.0 to avoid picking up breaking changes (#1028)

### Internal/Other Changes

- Updated bundled Claude CLI to version 2.1.172

## 0.2.95

### Internal/Other Changes

- Updated bundled Claude CLI to version 2.1.170

## 0.2.94

### Internal/Other Changes

- Updated bundled Claude CLI to version 2.1.169

## 0.2.93

### Internal/Other Changes

- Updated bundled Claude CLI to version 2.1.167

## 0.2.92

### Internal/Other Changes

- Updated bundled Claude CLI to version 2.1.166

## 0.2.91

### Internal/Other Changes

- Switched test suite from `pytest-asyncio` to anyio's pytest plugin, running every async test under both asyncio and trio backends to catch backend-specific regressions in CI (#1021)
- Updated bundled Claude CLI to version 2.1.165

## 0.2.90

### Internal/Other Changes

- Updated bundled Claude CLI to version 2.1.163

## 0.2.89

### Internal/Other Changes

- Updated bundled Claude CLI to version 2.1.162

## 0.2.88

### Bug Fixes

- **Trio compatibility for session stores**: Ported `session_store` code paths (`TranscriptMirrorBatcher`, `session_resume`, `sessions`) from raw `asyncio` primitives to `anyio`, fixing a crash (`TypeError: trio.run received unrecognized yield message`) when passing `session_store=` to `query()` or `ClaudeSDKClient` under trio (#990)

### Internal/Other Changes

- Switched e2e CI jobs (`test-e2e`, `test-e2e-docker`, `test-examples`) from a static API key to Workload Identity Federation, using short-lived OIDC tokens with automatic refresh (#1018)
- Updated bundled Claude CLI to version 2.1.161

## 0.2.87

### Internal/Other Changes

- Updated bundled Claude CLI to version 2.1.150
- Switched CI workflows from a static API key to Workload Identity Federation for Claude authentication, using short-lived tokens instead of long-lived secrets (#984)

## 0.2.86

### Internal/Other Changes

- Updated bundled Claude CLI to version 2.1.149

## 0.2.85

### Internal/Other Changes

- Updated bundled Claude CLI to version 2.1.148

## 0.2.84

### Internal/Other Changes

- Updated bundled Claude CLI to version 2.1.147

## 0.2.83

### Internal/Other Changes

- Updated bundled Claude CLI to version 2.1.146

## 0.2.82

### New Features

- **`EffortLevel` type export**: Added a public `EffortLevel` type alias for Claude effort string levels (`"low"`, `"medium"`, `"high"`, `"max"`, `"xhigh"`) and exported it from the package root, making it available for downstream SDK wrappers and type annotations (#951)

### Bug Fixes

- **Stderr callback isolation**: Fixed an issue where a user-provided `stderr` callback that raises an exception would silently terminate the stderr reader loop, dropping all subsequent stderr lines for the rest of the session. Exceptions are now caught per-line so a failing callback does not prevent delivery of later lines (#932)
- **`CancelledError` in eager-flush done callback**: Fixed noisy `Exception in callback` log messages on shutdown when pending eager-flush tasks were cancelled. The done callback now gracefully handles `CancelledError` instead of unconditionally calling `Task.exception()` (#931)
- **Tighter `permission_suggestions` type**: Replaced `list[Any] | None` with `list[dict[str, Any]] | None` on `SDKControlPermissionRequest.permission_suggestions`, enabling proper type-checking on consumers of that field (#955)
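
The stderr callback isolation can be sketched as a synchronous loop with the `try` placed inside it. `pump_stderr` is a hypothetical helper.

```python
from typing import Callable, Iterable


def pump_stderr(lines: Iterable[str], callback: Callable[[str], None]) -> None:
    """Hypothetical reader loop that survives a failing callback."""
    for line in lines:
        try:
            callback(line)
        except Exception:
            # Caught per line, so the loop moves on to the next one.
            continue


delivered: list[str] = []


def flaky(line: str) -> None:
    if line == "bad":
        raise RuntimeError("callback bug")
    delivered.append(line)


pump_stderr(["first", "bad", "last"], flaky)  # delivered == ["first", "last"]
```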

### Documentation

- Clarified that `hooks` dispatch for a given event is concurrent (all matchers fire in parallel), not sequential, so order-dependent designs such as a rate limiter gating subsequent hooks cannot be relied on (#956)

### Internal/Other Changes

- Bumped the `mcp` dependency lower bound to `>=1.23.0` to address GHSA-9h52-p55h-vw2f (CVE-2025-66416): older versions leave DNS rebinding protection disabled by default (#927)
- Stabilized eager-flush transcript mirror tests with deterministic wait helpers instead of fixed `asyncio.sleep(0)` yields (#933)
- Updated bundled Claude CLI to version 2.1.142

## 0.1.81

### Internal/Other Changes

- Updated bundled Claude CLI to version 2.1.139

## 0.1.80

### Internal/Other Changes

- Updated bundled Claude CLI to version 2.1.138

## 0.1.79

### Internal/Other Changes

- Updated bundled Claude CLI to version 2.1.137

## 0.1.78

### Internal/Other Changes

- Updated bundled Claude CLI to version 2.1.136

## 0.1.77

### Bug Fixes

- **Actionable error messages after error results**: Replaced the generic `Command failed with exit code 1` exception raised after an error result with one carrying the result's actual error text (e.g. "Reached maximum number of turns"), matching the TypeScript SDK behavior (#918)

### Documentation

- Deprecated `"Skill"` in `allowed_tools` in favor of the `skills` option on `ClaudeAgentOptions`, which provides more granular control over available skills (#924)

### Internal/Other Changes

- Updated bundled Claude CLI to version 2.1.133

## 0.1.76

### New Features

- **API error status on result messages**: Added `api_error_status: int | None` to `ResultMessage`, surfacing the HTTP status code (e.g. 429, 500, 529) from failing API calls. This provides a safe-to-log field for classifying API failures when `is_error=True` (#923)

### Bug Fixes

- **Permission suggestions deserialization**: Fixed `ToolPermissionContext.suggestions` containing raw dicts instead of `PermissionUpdate` instances. Added `PermissionUpdate.from_dict()` so suggestions from `can_use_tool` callbacks can be inspected and echoed back in `PermissionResultAllow(updated_permissions=...)` without `AttributeError` (#920)

### Internal/Other Changes

- Pinned third-party GitHub Actions to immutable commit SHAs (#919)
- Updated bundled Claude CLI to version 2.1.132

## 0.1.75

### Internal/Other Changes

- Updated bundled Claude CLI to version 2.1.131

## 0.1.74

### New Features

- **Hook event streaming**: Added `include_hook_events` option to `ClaudeAgentOptions`. When set, hook events (PreToolUse, PostToolUse, Stop, etc.) are emitted by the CLI and yielded from the message stream as `HookEventMessage`, matching the TypeScript SDK's `includeHookEvents` (#917)
- **Defer hook decision**: Added support for the `"defer"` hook decision in `PreToolUseHookSpecificOutput.permissionDecision` and a new `DeferredToolUse` dataclass on `ResultMessage.deferred_tool_use`, matching the TypeScript SDK's deferred tool use round trip (#865)
- **Strict MCP config**: Added `strict_mcp_config` option to `ClaudeAgentOptions`. When `True`, the CLI only uses MCP servers passed via `mcp_servers`, ignoring project, user, and global MCP configurations for fully deterministic server sets (#915)
- **Permission context enrichment**: Added `decision_reason`, `blocked_path`, `title`, `display_name`, and `description` fields to `ToolPermissionContext`, enabling richer permission prompts in `can_use_tool` callbacks (#909)
- **`updatedToolOutput` for post-tool hooks**: Added `updatedToolOutput` to `PostToolUseHookSpecificOutput` for replacing the output of any tool, not just MCP tools, before it reaches the model (#911)
- **`xhigh` effort level**: Added `"xhigh"`, an Opus 4.7-specific level that falls back to `high` on other models, to the `effort` Literal on `ClaudeAgentOptions` and `AgentDefinition` (#914)
- **Subprocess cleanup on parent exit**: Registered an `atexit` handler that terminates live CLI subprocesses when the parent process exits, preventing orphaned `claude` processes (#916)

### Bug Fixes

- **`ResourceWarning` on disconnect**: Fixed `ResourceWarning: Unclosed <MemoryObjectReceiveStream>` emitted on `ClaudeSDKClient` disconnect and `query()` cleanup by closing the receive stream at the consumer boundary (#908)
- **Session `created_at` timestamp**: Fixed `list_sessions()` returning `created_at=None` for sessions whose first JSONL record lacks a `timestamp` field by scanning the full head buffer instead of only the first line (#907)
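
A sketch of the `created_at` scan over a head buffer. `first_timestamp` and the sample records are hypothetical.

```python
import json
from typing import Optional


def first_timestamp(head: str) -> Optional[str]:
    """Hypothetical helper: first timestamp found anywhere in the head buffer."""
    for line in head.splitlines():
        record = json.loads(line)
        if isinstance(record, dict) and record.get("timestamp"):
            return record["timestamp"]
    return None


# Hypothetical records: the first has no timestamp, the second does.
head = '{"type": "meta"}\n{"type": "user", "timestamp": "2025-01-01T00:00:00Z"}'
created_at = first_timestamp(head)  # "2025-01-01T00:00:00Z"
```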

### Documentation

- Clarified that `can_use_tool` fires only on `"ask"` permission decisions, not on `"allow"` or `"deny"` (#912)

### Internal/Other Changes

- Updated bundled Claude CLI to version 2.1.129

## 0.1.73

### New Features

- **Eager session store flushing**: Added `session_store_flush` option to `ClaudeAgentOptions` (`"batched"` or `"eager"`). When set to `"eager"`, the transcript mirror delivers frames to `SessionStore.append()` in near-real-time instead of waiting for the end-of-turn flush, enabling live-tailing UIs, cross-process resume, and crash-durability use cases (#905)
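
A simplified sketch of the difference between the two modes. `MemoryStore` and `mirror_turn` are hypothetical. In the SDK, `"eager"` triggers a background flush after every frame and `"batched"` flushes once per turn or when the buffer fills; this sketch awaits each flush inline and ignores the buffer limit.

```python
import asyncio


class MemoryStore:
    """Hypothetical store that records each append() call."""

    def __init__(self) -> None:
        self.calls: list[list[dict]] = []

    async def append(self, key: dict, entries: list[dict]) -> None:
        self.calls.append(entries)


async def mirror_turn(
    key: dict, frames: list[dict], store: MemoryStore, flush: str
) -> None:
    """Hypothetical mirror for a single turn."""
    pending: list[dict] = []
    for frame in frames:
        if flush == "eager":
            await store.append(key, [frame])  # Flush after every frame.
        else:
            pending.append(frame)
    if pending:
        await store.append(key, pending)  # End-of-turn flush.


key = {"project_key": "my-project", "session_id": "my-session"}
frames = [{"n": 1}, {"n": 2}, {"n": 3}]
batched, eager = MemoryStore(), MemoryStore()
asyncio.run(mirror_turn(key, frames, batched, "batched"))  # One call.
asyncio.run(mirror_turn(key, frames, eager, "eager"))  # Three calls.
```

In this sketch, eager mode trades more store writes for losing less of the turn if the process crashes midway.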

### Internal/Other Changes

- Updated bundled Claude CLI to version 2.1.128

## 0.1.72

### Internal/Other Changes

- Updated bundled Claude CLI to version 2.1.126

## 0.1.71

### New Features

- **Domain allowlist fields for sandbox network config**: Added `allowedDomains`, `deniedDomains`, `allowManagedDomainsOnly`, and `allowMachLookup` fields to `SandboxNetworkConfig`, bringing parity with the TypeScript schema and enabling Python SDK users to configure network allowlists with proper type hints (#893)

### Internal/Other Changes

- Updated bundled Claude CLI to version 2.1.123

## 0.1.70

### Bug Fixes

- **In-process MCP tool results silently lost with older `mcp` versions**: Bumped the `mcp` dependency floor to `>=1.19.0`. Older versions mishandled `CallToolResult` returns from SDK MCP tool handlers, causing the model to receive a validation-error blob instead of the actual tool output (#891)
- **Trio nursery corruption on early cancellation**: Fixed `RuntimeError: Nursery stack corrupted` when breaking out of `query()` iteration inside a trio nursery with `options.stderr` set. The stderr reader now uses `spawn_detached()` instead of manually managing a task group, matching the approach already used for the read loop (#885)

### Internal/Other Changes

- Updated bundled Claude CLI to version 2.1.122

## 0.1.69

### Documentation

- Added docstrings to `ClaudeAgentOptions` fields for improved IDE autocompletion and inline documentation (#873)

### Internal/Other Changes

- Updated bundled Claude CLI to version 2.1.121

## 0.1.68

### Internal/Other Changes

- Updated bundled Claude CLI to version 2.1.119

## 0.1.67

### Bug Fixes

- **Trio compatibility restored**: Fixed `RuntimeError: no running event loop` when using `ClaudeSDKClient` or `query()` under trio, a regression introduced in v0.1.51. The SDK now uses `sniffio` to select the correct async primitive (`asyncio.Task` or `trio.lowlevel.spawn_system_task`) at runtime, while preserving the asyncio CPU-spin and cancel-scope fixes from #746 (#870)

### Internal/Other Changes

- Updated bundled Claude CLI to version 2.1.120
- Added `sniffio>=1.0.0` as an explicit runtime dependency (already a transitive dependency of `anyio`)

## 0.1.66

### Internal/Other Changes

- Updated bundled Claude CLI to version 2.1.119

## 0.1.65

### New Features

- **Batch session summaries**: Added the optional `SessionStore.list_session_summaries()` protocol method and the `fold_session_summary()` helper for O(1)-per-session list views. Stores that maintain append-time summary sidecars can now serve `list_sessions_from_store()` without loading full transcripts, reducing round-trips from N to 1 for N sessions (#847)
- **Import local sessions to store**: Added `import_session_to_store()` for replaying a local on-disk session into any `SessionStore` adapter, enabling migration from local storage to remote stores (#858)
- **Thinking display control**: Added `display` field to `ThinkingConfig` types, forwarded as `--thinking-display` to the CLI. This lets callers override Opus 4.7's default `"omitted"` behavior and receive summarized thinking text (#830)
- **Server tool use and advisor result blocks**: Added `ServerToolUseBlock` and `AdvisorToolResultBlock` content block types, surfacing server-executed tool calls (e.g., `advisor`, `web_search`) and their results that were previously silently dropped (#836)

### Bug Fixes

- **Missing content blocks**: Fixed `server_tool_use` and `advisor_tool_result` content blocks being silently dropped by the message parser, which caused messages carrying only server-side tool calls to arrive as empty `AssistantMessage(content=[])` (#836)

### Documentation

- Fixed misleading `permission_mode` docstrings: `dontAsk` is now correctly described as denying unapproved tools (the description was inverted), and `auto` is documented as using a model classifier (#863)

### Internal/Other Changes

- Dropped `--debug-to-stderr` detection from the transport layer in preparation for CLI flag removal; stderr piping now depends solely on whether a `stderr` callback is registered (#860)
- Added bounded retry on session mirror append and UUID idempotency documentation (#857)
- Updated bundled Claude CLI to version 2.1.118

## 0.1.64

### New Features

- **SessionStore adapter**: Full SessionStore support at parity with the TypeScript SDK. Includes a `SessionStore` protocol with 5 methods (`append`, `load`, `list_sessions`, `delete`, `list_subkeys`), `InMemorySessionStore` reference implementation, transcript mirroring via `--session-mirror`, session resume from store, and 9 new async store-backed helper functions (`list_sessions_from_store`, `get_session_messages_from_store`, `fork_session_via_store`, etc.). Also adds a 13-contract conformance test harness at `claude_agent_sdk.testing.run_session_store_conformance` for third-party adapter authors (#837)
- **Reference SessionStore adapters**: Added three copy-in reference `SessionStore` adapters under `examples/session_stores/`: S3 (JSONL part files, mirroring the TypeScript S3 reference), Redis (RPUSH/LRANGE lists plus a sorted-set index), and Postgres (`asyncpg` with jsonb rows). They are not shipped in the wheel; users copy the file they need into their project (#842)

### Internal/Other Changes

- Updated bundled Claude CLI to version 2.1.116

## 0.1.63

### Internal/Other Changes

- Updated bundled Claude CLI to version 2.1.114

## 0.1.62

### New Features

- **Top-level `skills` option**: Added `skills` parameter to `ClaudeAgentOptions` for enabling skills on the main session without manually configuring `allowed_tools` and `setting_sources`. Supports `"all"` for every discovered skill, a list of named skills, or `[]` to suppress all skills (#804)
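
A short configuration sketch of the three accepted forms, assuming `claude-agent-sdk` 0.1.62 or later is installed. The skill name `"code-review"` is a hypothetical placeholder.

```python
from claude_agent_sdk import ClaudeAgentOptions

# Enable every discovered skill.
all_skills = ClaudeAgentOptions(skills="all")

# Enable only the named skills ("code-review" is a hypothetical skill name).
some_skills = ClaudeAgentOptions(skills=["code-review"])

# Suppress all skills.
no_skills = ClaudeAgentOptions(skills=[])
```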

### Internal/Other Changes

- Updated bundled Claude CLI to version 2.1.113

## 0.1.61

### Internal/Other Changes

- Updated bundled Claude CLI to version 2.1.112

## 0.1.60

### New Features

- **Subagent transcript helpers**: Added `list_subagents()` and `get_subagent_messages()` session helpers for reading subagent transcripts, enabling inspection of subagent message chains spawned during a session (#825)
- **Distributed tracing**: Propagate W3C trace context (`TRACEPARENT`/`TRACESTATE`) to the CLI subprocess when an OpenTelemetry span is active, connecting SDK and CLI traces end-to-end. OpenTelemetry support is optional; install it with `pip install "claude-agent-sdk[otel]"` (#821)
- **Cascading session deletion**: `delete_session()` now removes the sibling subagent transcript directory alongside the session file, matching TypeScript SDK behavior (#805)
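
To show what trace propagation puts in the child environment, here is a minimal sketch that formats a W3C `traceparent` value by hand. `with_trace_context` is a hypothetical helper; real code would normally let OpenTelemetry produce these values from the active span.

```python
def with_trace_context(
    env: dict[str, str],
    trace_id: int,
    span_id: int,
    sampled: bool,
    tracestate: str = "",
) -> dict[str, str]:
    """Return a copy of `env` carrying W3C trace context (hypothetical helper)."""
    child_env = dict(env)
    # Format: version, 32-hex trace ID, 16-hex parent span ID, 2-hex flags.
    child_env["TRACEPARENT"] = f"00-{trace_id:032x}-{span_id:016x}-{int(sampled):02x}"
    if tracestate:
        child_env["TRACESTATE"] = tracestate
    return child_env


child_env = with_trace_context(
    {}, 0x4BF92F3577B34DA6A3CE929D0E0E4736, 0x00F067AA0BA902B7, sampled=True
)
```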

### Bug Fixes

- **Empty setting sources**: Fixed `setting_sources=[]` being silently dropped (treated as falsy), which caused the CLI to load default settings instead of disabling all filesystem settings. An empty list now correctly passes `--setting-sources=` to disable all sources (#822)

### Internal/Other Changes

- Updated bundled Claude CLI to version 2.1.111

## 0.1.59

### Internal/Other Changes

- Updated bundled Claude CLI to version 2.1.105

## 0.1.58

### Internal/Other Changes

- Updated bundled Claude CLI to version 2.1.97

## 0.1.57

### New Features

- **Cross-user prompt caching**: Added `exclude_dynamic_sections` option to `SystemPromptPreset`, enabling cross-user prompt cache hits by moving per-user dynamic sections (working directory, memory, git status) out of the system prompt (#797)
- **Auto permission mode**: Added `"auto"` to the `PermissionMode` type, bringing parity with the TypeScript SDK and CLI v2.1.90+ (#785)

### Bug Fixes

- **Thinking configuration**: Fixed `thinking={"type": "adaptive"}` incorrectly mapping to `--max-thinking-tokens 32000` instead of `--thinking adaptive`. The `disabled` type similarly now uses `--thinking disabled` instead of `--max-thinking-tokens 0`, matching the TypeScript SDK behavior (#796)
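
The corrected mapping can be sketched as follows. `thinking_args` is a hypothetical helper; the `adaptive` and `disabled` branches follow the entry above.

```python
def thinking_args(thinking: dict) -> list[str]:
    """Map a thinking config to CLI arguments (hypothetical helper)."""
    kind = thinking["type"]
    if kind in ("adaptive", "disabled"):
        return ["--thinking", kind]
    raise ValueError(f"thinking type not covered by this sketch: {kind}")


adaptive = thinking_args({"type": "adaptive"})  # ["--thinking", "adaptive"]
```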

### Internal/Other Changes

- Updated bundled Claude CLI to version 2.1.96

## 0.1.56

### Internal/Other Changes

- Updated bundled Claude CLI to version 2.1.92

## 0.1.55

### Bug Fixes

- **MCP large tool results**: Forward `maxResultSizeChars` from `ToolAnnotations` via `_meta` to bypass Zod annotation stripping in the CLI, fixing silent truncation of large MCP tool results (>50K chars) (#756)

### Internal/Other Changes

- Updated bundled Claude CLI to version 2.1.91

## 0.1.53

### Bug Fixes

- **Setting sources flag**: Fixed `--setting-sources` being passed as an empty string when not provided, which caused the CLI to misparse subsequent flags (#778)
- **String prompt deadlock**: Fixed a deadlock that occurred when `query()` was used with a string prompt and hooks or MCP servers that trigger many tool calls. `wait_for_result_and_end_input()` is now spawned as a background task (#780)

### Internal/Other Changes

- Updated bundled Claude CLI to version 2.1.88

## 0.1.52

### New Features

- **Context usage**: Added `get_context_usage()` method to `ClaudeSDKClient` for querying context window usage by category (#764)
- **Annotated parameter descriptions**: The `@tool` decorator and `create_sdk_mcp_server` now support `typing.Annotated` for per-parameter descriptions in JSON Schema (#762)
- **ToolPermissionContext fields**: Exposed `tool_use_id` and `agent_id` in `ToolPermissionContext` for distinguishing parallel permission requests (#754)
- **Session ID option**: Added `session_id` option to `ClaudeAgentOptions` for specifying custom session IDs (#750)
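
One way `typing.Annotated` metadata can become per-parameter descriptions is sketched below. `to_json_schema` is a hypothetical helper covering only primitive types; using the first string in the metadata and marking every parameter as required are assumptions.

```python
from typing import Annotated, get_args, get_origin

_JSON_TYPES = {str: "string", int: "integer", float: "number", bool: "boolean"}


def to_json_schema(params: dict[str, object]) -> dict:
    """Convert a name-to-type mapping into JSON Schema (hypothetical helper)."""
    properties = {}
    for name, hint in params.items():
        description = None
        if get_origin(hint) is Annotated:
            hint, *metadata = get_args(hint)
            # Assumption: the first string in the metadata is the description.
            description = next((m for m in metadata if isinstance(m, str)), None)
        prop = {"type": _JSON_TYPES[hint]}
        if description is not None:
            prop["description"] = description
        properties[name] = prop
    # Assumption: every parameter is required.
    return {"type": "object", "properties": properties, "required": list(properties)}


schema = to_json_schema({"city": Annotated[str, "City to look up"], "days": int})
```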

### Bug Fixes

- **String prompt in connect()**: Fixed `connect(prompt="...")` silently dropping the string prompt, causing `receive_messages()` to hang indefinitely (#769)
- **Cancel request handling**: Implemented `control_cancel_request` handling so in-flight hook callbacks are properly cancelled when the CLI abandons them (#751)

### Internal/Other Changes

- Updated bundled Claude CLI to version 2.1.87
- Increased CI timeout for example tests and reduced sleep duration in error handling example (#760)

## 0.1.51

### New Features

- **Session management**: Added `fork_session()`, `delete_session()`, and offset-based pagination for session listing (#744)
- **Task budget**: Added `task_budget` option for token budget management (#747)
- **SystemPromptFile**: Added support for `--system-prompt-file` CLI flag via `SystemPromptFile` (#591)
- **AgentDefinition fields**: Added `disallowedTools`, `maxTurns`, and `initialPrompt` to `AgentDefinition` (#759)
- **Preserved fields**: Preserve previously dropped fields on `AssistantMessage` and `ResultMessage` for forward compatibility (#718)

### Bug Fixes

- **Python 3.10 compatibility**: Use `typing_extensions.TypedDict` on Python 3.10 for `NotRequired` support (#761)
- **ResultMessage errors field**: Added missing `errors` field to `ResultMessage` (#749)
- **Async generator cleanup**: Resolved cross-task cancel scope `RuntimeError` on async generator cleanup (#746)
- **MCP tool input_schema**: Convert `TypedDict` input_schema to proper JSON Schema in SDK MCP tools (#736)
- **initialize_timeout**: Pass `initialize_timeout` from env var in `query()` (#743)
- **Async event loop blocking**: Defer CLI discovery to `connect()` to avoid blocking async event loops (#722)
- **Permission mode**: Added missing `dontAsk` permission mode to types (#719)
- **Environment filtering**: Filter `CLAUDECODE` env var from subprocess environment (#732)
- **Process cleanup**: Added `SIGKILL` fallback when `SIGTERM` handler blocks in `close()` (#729)
- **Duplicate warning**: Removed the duplicate version warning and included the CLI path in the remaining one (#720)
- **MCP resource types**: Handle `resource_link` and embedded resource content types in SDK MCP tools (#725)
- **Stdin timeout**: Removed stdin timeout for hooks and SDK MCP servers (#731)
- **Stdout parsing**: Skip non-JSON lines on CLI stdout to prevent buffer corruption (#723)
- **MCP error propagation**: Propagate `is_error` flag from SDK MCP tool results (#717)
- **Install script**: Retry the `install.sh` fetch on HTTP 429, using `pipefail` and jitter (#708)
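
The `SIGKILL` fallback listed under process cleanup follows a common terminate-then-kill pattern. A minimal synchronous sketch, assuming a POSIX system; `stop` and its grace period are hypothetical, and the child is a stand-in that ignores `SIGTERM`.

```python
import subprocess
import sys


def stop(proc: subprocess.Popen, grace: float) -> int:
    """Send SIGTERM, then SIGKILL if the process outlives `grace` seconds."""
    proc.terminate()  # SIGTERM on POSIX
    try:
        return proc.wait(timeout=grace)
    except subprocess.TimeoutExpired:
        proc.kill()  # SIGKILL cannot be caught or ignored
        return proc.wait()


STUBBORN_CHILD = (
    "import signal, time\n"
    "signal.signal(signal.SIGTERM, signal.SIG_IGN)\n"
    "print('ready', flush=True)\n"
    "time.sleep(60)\n"
)

with subprocess.Popen(
    [sys.executable, "-c", STUBBORN_CHILD], stdout=subprocess.PIPE, text=True
) as child:
    child.stdout.readline()  # wait until the child is ignoring SIGTERM
    exit_code = stop(child, grace=0.5)
```

On POSIX, a negative return code is the number of the signal that ended the process, so a killed child reports `-9`.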

### Internal/Other Changes

- Updated bundled Claude CLI to version 2.1.85

## 0.1.50

### New Features

- **Session info**: Added `tag` and `created_at` fields to `SDKSessionInfo` and new `get_session_info()` function for retrieving session metadata (#667)

### Internal/Other Changes

- Updated bundled Claude CLI to version 2.1.81
- Hardened PyPI publish workflow against partial-upload failures (#700)
- Added daily PyPI storage quota monitoring (#705)

## 0.1.49

### New Features

- **AgentDefinition**: Added `skills`, `memory`, and `mcpServers` fields (#684)
- **AssistantMessage usage**: Preserve per-turn `usage` on `AssistantMessage` (#685)
- **Session tagging**: Added `tag_session()` with Unicode sanitization (#670)
- **Session renaming**: Added `rename_session()` (#668)
- **RateLimitEvent**: Added typed `RateLimitEvent` message (#648)

### Bug Fixes

- **CLAUDE_CODE_ENTRYPOINT**: Use default-if-absent semantics to match TS SDK (#686)
- **Fine-grained tool streaming**: Reverted the env-var workaround from 0.1.48; partial-message delivery is now handled upstream (#671)
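
Default-if-absent means a value the caller already set is left alone. A minimal sketch; `build_env` is a hypothetical helper and the default value `"sdk-py"` is an assumption.

```python
def build_env(inherited: dict[str, str]) -> dict[str, str]:
    """Copy the environment and fill in the entrypoint only if it is missing."""
    env = dict(inherited)
    env.setdefault("CLAUDE_CODE_ENTRYPOINT", "sdk-py")  # assumed default value
    return env


defaulted = build_env({})
preserved = build_env({"CLAUDE_CODE_ENTRYPOINT": "my-app"})  # hypothetical value
```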

### Internal/Other Changes

- Updated bundled Claude CLI to version 2.1.77
- Added macOS x86_64 wheel to the published matrix (#661)
- Upload wheel-check artifacts in CI (#662)
- Docs: clarified `allowed_tools` as a permission allowlist (#649)

## 0.1.48

### Bug Fixes

- **Fine-grained tool streaming**: Fixed `include_partial_messages=True` not delivering `input_json_delta` events by enabling the `CLAUDE_CODE_ENABLE_FINE_GRAINED_TOOL_STREAMING` environment variable in the subprocess. This regression affected versions 0.1.36 through 0.1.47 for users without the server-side feature flag (#644)

### Internal/Other Changes

- Updated bundled Claude CLI to version 2.1.71

## 0.1.47

### Internal/Other Changes

- Updated bundled Claude CLI to version 2.1.70

## 0.1.46

### New Features

- **Session history functions**: Added `list_sessions()` and `get_session_messages()` top-level functions for retrieving past session data (#622)
- **MCP control methods**: Added `add_mcp_server()`, `remove_mcp_server()`, and typed `McpServerStatus` for runtime MCP server management (#620)
- **Typed task messages**: Added `TaskStarted`, `TaskProgress`, and `TaskNotification` message subclasses for better type safety when handling task-related events (#621)
- **ResultMessage stop_reason**: Added `stop_reason` field to `ResultMessage` for inspecting why a conversation turn ended (#619)
- **Hook input enhancements**: Added `agent_id` and `agent_type` fields to tool-lifecycle hook inputs (`PreToolUseHookInput`, `PostToolUseHookInput`, `PostToolUseFailureHookInput`) (#628)

### Bug Fixes

- **String prompt MCP initialization**: Fixed an issue where passing a string prompt would close stdin before MCP server initialization completed, causing MCP servers to fail to register (#630)

### Internal/Other Changes

- Updated bundled Claude CLI to version 2.1.69

## 0.1.45

### Internal/Other Changes

- Updated bundled Claude CLI to version 2.1.63

## 0.1.44

### Internal/Other Changes

- Updated bundled Claude CLI to version 2.1.59

## 0.1.43

### Internal/Other Changes

- Updated bundled Claude CLI to version 2.1.56

## 0.1.42

### Internal/Other Changes

- Updated bundled Claude CLI to version 2.1.55

## 0.1.41

### Internal/Other Changes

- Updated bundled Claude CLI to version 2.1.52

## 0.1.40

### Bug Fixes

- **Unknown message type handling**: Fixed an issue where unrecognized CLI message types (e.g., `rate_limit_event`) would crash the session by raising `MessageParseError`. Unknown message types are now silently skipped, making the SDK forward-compatible with future CLI message types (#598)
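
Skipping unknown types instead of raising can be sketched as a filter over the message stream. `known_messages` and the set of recognized types are hypothetical; `rate_limit_event` is the example from the entry above.

```python
from collections.abc import Iterable, Iterator

# Assumption: a small stand-in for the types the parser understands.
KNOWN_TYPES = {"user", "assistant", "result"}


def known_messages(stream: Iterable[dict]) -> Iterator[dict]:
    """Yield recognized messages and skip the rest (hypothetical helper)."""
    for message in stream:
        if message.get("type") in KNOWN_TYPES:
            yield message


stream = [{"type": "assistant"}, {"type": "rate_limit_event"}, {"type": "result"}]
types = [m["type"] for m in known_messages(stream)]  # ["assistant", "result"]
```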

### Internal/Other Changes

- Updated bundled Claude CLI to version 2.1.51

## 0.1.39

### Internal/Other Changes

- Updated bundled Claude CLI to version 2.1.49

## 0.1.38

### Internal/Other Changes

- Updated bundled Claude CLI to version 2.1.47

## 0.1.37

### Internal/Other Changes

- Updated bundled Claude CLI to version 2.1.44

## 0.1.36

### New Features

- **Thinking configuration**: Added `ThinkingConfig` types (`ThinkingConfigAdaptive`, `ThinkingConfigEnabled`, `ThinkingConfigDisabled`) and `thinking` field to `ClaudeAgentOptions` for fine-grained control over extended thinking behavior. The new `thinking` field takes precedence over the now-deprecated `max_thinking_tokens` field (#565)
- **Effort option**: Added `effort` field to `ClaudeAgentOptions` supporting `"low"`, `"medium"`, `"high"`, and `"max"` values for controlling thinking depth (#565)

### Internal/Other Changes

- Updated bundled Claude CLI to version 2.1.42

## 0.1.35

### Internal/Other Changes

- Updated bundled Claude CLI to version 2.1.39

## 0.1.34

### Internal/Other Changes

- Updated bundled Claude CLI to version 2.1.38
- Updated CI workflows to use Claude Opus 4.6 model (#556)

## 0.1.33

### Internal/Other Changes

- Updated bundled Claude CLI to version 2.1.37

## 0.1.32

### Internal/Other Changes

- Updated bundled Claude CLI to version 2.1.36

## 0.1.31

### New Features

- **MCP tool annotations support**: Added support for MCP tool annotations via the `@tool` decorator's new `annotations` parameter, allowing developers to specify metadata hints like `readOnlyHint`, `destructiveHint`, `idempotentHint`, and `openWorldHint`. Re-exported `ToolAnnotations` from `claude_agent_sdk` for convenience (#551)

### Bug Fixes

- **Large agent definitions**: Fixed an issue where large agent definitions would silently fail to register due to platform-specific CLI argument size limits (ARG_MAX). Agent definitions are now sent via the initialize control request through stdin, matching the TypeScript SDK approach and allowing arbitrarily large agent payloads (#468)
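
Data written to a pipe is not subject to argument size limits, which is why moving the payload to stdin helps. A minimal sketch; the request shape and agent name are hypothetical, and a small Python program stands in for the CLI.

```python
import json
import subprocess
import sys

# Hypothetical request shape with a 1,000,000-character prompt.
request = {"subtype": "initialize", "agents": {"reviewer": {"prompt": "x" * 1_000_000}}}

# Stand-in for the CLI: read one JSON line from stdin and report the prompt length.
CHILD = (
    "import json, sys\n"
    "req = json.loads(sys.stdin.readline())\n"
    "print(len(req['agents']['reviewer']['prompt']))\n"
)

result = subprocess.run(
    [sys.executable, "-c", CHILD],
    input=json.dumps(request) + "\n",  # payload travels over stdin, not argv
    capture_output=True,
    text=True,
    check=True,
)
received = int(result.stdout)
```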

### Internal/Other Changes

- Updated bundled Claude CLI to version 2.1.33

## 0.1.30

### Internal/Other Changes

- Updated bundled Claude CLI to version 2.1.32

## 0.1.29

### New Features

- **New hook events**: Added support for three new hook event types (#545):
  - `Notification` — for handling notification events with `NotificationHookInput` and `NotificationHookSpecificOutput`
  - `SubagentStart` — for handling subagent startup with `SubagentStartHookInput` and `SubagentStartHookSpecificOutput`
  - `PermissionRequest` — for handling permission requests with `PermissionRequestHookInput` and `PermissionRequestHookSpecificOutput`

- **Enhanced hook input/output types**: Added missing fields to existing hook types (#545):
  - `PreToolUseHookInput`: added `tool_use_id`
  - `PostToolUseHookInput`: added `tool_use_id`
  - `SubagentStopHookInput`: added `agent_id`, `agent_transcript_path`, `agent_type`
  - `PreToolUseHookSpecificOutput`: added `additionalContext`
  - `PostToolUseHookSpecificOutput`: added `updatedMCPToolOutput`

### Internal/Other Changes

- Updated bundled Claude CLI to version 2.1.31

## 0.1.28

### Bug Fixes

- **AssistantMessage error field**: Fixed the `AssistantMessage.error` field not being populated because it was read from the wrong data path. The field is now read from the top level of the response (#506)

### Internal/Other Changes

- Updated bundled Claude CLI to version 2.1.30

## 0.1.27

### Internal/Other Changes

- Updated bundled Claude CLI to version 2.1.29

## 0.1.26

### New Features

- **PostToolUseFailure hook event**: Added `PostToolUseFailure` hook event type for handling tool use failures, including `PostToolUseFailureHookInput` and `PostToolUseFailureHookSpecificOutput` types (#535)

### Internal/Other Changes

- Updated bundled Claude CLI to version 2.1.27

## 0.1.25

### Internal/Other Changes

- Updated bundled Claude CLI to version 2.1.23

## 0.1.24

### Internal/Other Changes

- Updated bundled Claude CLI to version 2.1.22

## 0.1.23

### Features

- **MCP status querying**: Added public `get_mcp_status()` method to `ClaudeSDKClient` for querying MCP server connection status without accessing private internals (#516)

### Internal/Other Changes

- Updated bundled Claude CLI to version 2.1.20

## 0.1.22

### Features

- Added `tool_use_result` field to `UserMessage` (#495)

### Bug Fixes

- Added permissions to release job in auto-release workflow (#504)

### Internal/Other Changes

- Updated bundled Claude CLI to version 2.1.19
- Extracted build-and-publish workflow into reusable component (#488)

## 0.1.21

### Internal/Other Changes

- Updated bundled Claude CLI to version 2.1.15

## 0.1.20

### Bug Fixes

- **Permission callback test reliability**: Improved robustness of permission callback end-to-end tests (#485)

### Documentation

- Updated Claude Agent SDK documentation link (#442)

### Internal/Other Changes

- Updated bundled Claude CLI to version 2.1.9
- **CI improvements**: Updated claude-code actions from `@beta` to `@v1` (#467)

## 0.1.19

### Internal/Other Changes

- Updated bundled Claude CLI to version 2.1.1
- **CI improvements**: Jobs requiring secrets now skip when running from forks (#451)
- Fixed YAML syntax error in create-release-tag workflow (#429)

## 0.1.18

### Internal/Other Changes

- **Docker-based test infrastructure**: Added Docker support for running e2e tests in containerized environments, helping catch Docker-specific issues (#424)
- Updated bundled Claude CLI to version 2.0.72

## 0.1.17

### New Features

- **UserMessage UUID field**: Added `uuid` field to `UserMessage` response type, making it easier to use the `rewind_files()` method by providing direct access to message identifiers needed for file checkpointing (#418)

### Internal/Other Changes

- Updated bundled Claude CLI to version 2.0.70

## 0.1.16

### Bug Fixes

- **Rate limit detection**: Fixed parsing of the `error` field in `AssistantMessage`, enabling applications to detect and handle API errors like rate limits. Previously, the `error` field was defined but never populated from CLI responses (#405)

### Internal/Other Changes

- Updated bundled Claude CLI to version 2.0.68

## 0.1.15

### New Features

- **File checkpointing and rewind**: Added `enable_file_checkpointing` option to `ClaudeAgentOptions` and `rewind_files(user_message_id)` method to `ClaudeSDKClient` and `Query`. This enables reverting file changes made during a session back to a specific checkpoint, useful for exploring different approaches or recovering from unwanted modifications (#395)

### Documentation

- Added license and terms section to README (#399)

## 0.1.14

### Internal/Other Changes

- Updated bundled Claude CLI to version 2.0.62

## 0.1.13

### Bug Fixes

- **Faster error handling**: CLI errors (e.g., invalid session ID) now propagate to pending requests immediately instead of waiting for the 60-second timeout (#388)
- **Pydantic 2.12+ compatibility**: Fixed `PydanticUserError` caused by `McpServer` type only being imported under `TYPE_CHECKING` (#385)
- **Concurrent subagent writes**: Added write lock to prevent `BusyResourceError` when multiple subagents invoke MCP tools in parallel (#391)
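
A write lock makes concurrent writers take turns on a shared stream. This sketch swaps in `asyncio.Lock` and an in-memory list for illustration, where the unlocked symptom would be interleaved output rather than `BusyResourceError`; `LockedWriter` is a hypothetical name.

```python
import asyncio


class LockedWriter:
    """Hypothetical writer that lets one task write at a time."""

    def __init__(self) -> None:
        self._lock = asyncio.Lock()
        self.output: list[str] = []

    async def write(self, message: str) -> None:
        async with self._lock:
            for char in message:
                self.output.append(char)
                await asyncio.sleep(0)  # yield mid-write, as real I/O might


async def main() -> str:
    writer = LockedWriter()
    await asyncio.gather(writer.write("aaa\n"), writer.write("bbb\n"))
    return "".join(writer.output)


written = asyncio.run(main())
```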

### Internal/Other Changes

- Updated bundled Claude CLI to version 2.0.59

## 0.1.12

### New Features

- **Tools option**: Added `tools` option to `ClaudeAgentOptions` for controlling the base set of available tools, matching the TypeScript SDK. Supports three modes:
  - A list of tool names to make available (e.g., `["Read", "Edit", "Bash"]`)
  - An empty list `[]` to disable all built-in tools
  - A preset dict `{"type": "preset", "preset": "claude_code"}` to use the default Claude Code toolset
- **SDK beta support**: Added `betas` option to `ClaudeAgentOptions` for enabling Anthropic API beta features. Currently supports `"context-1m-2025-08-07"` for extended context window
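
A configuration sketch of both options, assuming `claude-agent-sdk` 0.1.12 or later is installed and that `betas` takes a list of strings.

```python
from claude_agent_sdk import ClaudeAgentOptions

# Only the named built-in tools.
limited = ClaudeAgentOptions(tools=["Read", "Edit", "Bash"])

# No built-in tools.
no_tools = ClaudeAgentOptions(tools=[])

# Default Claude Code toolset plus a beta feature.
preset = ClaudeAgentOptions(
    tools={"type": "preset", "preset": "claude_code"},
    betas=["context-1m-2025-08-07"],  # assumption: betas is a list of strings
)
```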

## 0.1.11

### Internal/Other Changes

- Updated bundled Claude CLI to version 2.0.57

## 0.1.10

### Internal/Other Changes

- Updated bundled Claude CLI to version 2.0.53

## 0.1.9

### Internal/Other Changes

- Updated bundled Claude CLI to version 2.0.49

## 0.1.8

### Features

- Claude Code is now included by default in the package, removing the requirement to install it separately. If you do wish to use a separately installed build, use the `cli_path` field in `Options`.

## 0.1.7

### Features

- **Structured outputs support**: Agents can now return validated JSON matching your schema. See https://docs.claude.com/en/docs/agent-sdk/structured-outputs. (#340)
- **Fallback model handling**: Added fallback model handling for reliability and parity with the TypeScript SDK. When the primary model is unavailable, the SDK automatically uses a fallback model (#317)
- **Local Claude CLI support**: Added support for using a locally installed Claude CLI from `~/.claude/local/claude`, enabling development and testing with custom Claude CLI builds (#302)

## 0.1.6

### Features

- **Max budget control**: Added `max_budget_usd` option to set a maximum spending limit in USD for SDK sessions. When the budget is exceeded, the session will automatically terminate, helping prevent unexpected costs (#293)
- **Extended thinking configuration**: Added `max_thinking_tokens` option to control the maximum number of tokens allocated for Claude's internal reasoning process. This allows fine-tuning of the balance between response quality and token usage (#298)

### Bug Fixes

- **System prompt defaults**: Fixed an issue where a default system prompt was used when none was specified. The SDK now uses an empty system prompt by default, giving users full control over agent behavior (#290)

## 0.1.5

### Features

- **Plugin support**: Added the ability to load Claude Code plugins programmatically through the SDK. Plugins can be specified using the new `plugins` field in `ClaudeAgentOptions` with a `SdkPluginConfig` type that supports loading local plugins by path. This enables SDK applications to extend functionality with custom commands and capabilities defined in plugin directories

## 0.1.4

### Features

- **Skip version check**: Added the `CLAUDE_AGENT_SDK_SKIP_VERSION_CHECK` environment variable. Set it to skip the minimum version check when the SDK connects to Claude Code. This is recommended only if Claude Code 2.0.0 or higher is already installed; otherwise some functionality may break
- SDK MCP server tool calls can now return image content blocks
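
A minimal sketch of a skippable version check. `needs_version_warning` is a hypothetical helper; treating any non-empty value as "skip" and expecting a plain `major.minor.patch` string are assumptions.

```python
from collections.abc import Mapping

MINIMUM_VERSION = (2, 0, 0)


def needs_version_warning(version: str, env: Mapping[str, str]) -> bool:
    """Return True if the installed version is too old (hypothetical helper)."""
    # Assumption: any non-empty value disables the check.
    if env.get("CLAUDE_AGENT_SDK_SKIP_VERSION_CHECK"):
        return False
    # Compare as integer tuples, since "1.10.0" < "1.9.0" as strings.
    return tuple(int(part) for part in version.split(".")) < MINIMUM_VERSION


too_old = needs_version_warning("1.0.128", {})  # True
```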

## 0.1.3

### Features

- **Strongly-typed hook inputs**: Added typed hook input structures (`PreToolUseHookInput`, `PostToolUseHookInput`, `UserPromptSubmitHookInput`, etc.) using `TypedDict` for better IDE autocomplete and type safety. Hook callbacks now receive fully typed input parameters

### Bug Fixes

- **Hook output field conversion**: Fixed a bug where Python-safe field names (`async_`, `continue_`) in hook outputs were not converted to the CLI format (`async`, `continue`), so those hook control fields were silently ignored. The SDK now converts the field names automatically when communicating with the CLI
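
The underscore suffix exists because `async` and `continue` are Python keywords. A minimal sketch of the renaming step; `to_cli_format` is a hypothetical helper, and renaming only top-level keys is an assumption.

```python
_CLI_NAMES = {"async_": "async", "continue_": "continue"}


def to_cli_format(hook_output: dict) -> dict:
    """Rename Python-safe keys to their CLI names (hypothetical helper)."""
    # Assumption: only top-level keys need renaming; other keys pass through.
    return {_CLI_NAMES.get(key, key): value for key, value in hook_output.items()}


converted = to_cli_format({"continue_": False, "stopReason": "blocked"})
```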

### Internal/Other Changes

- **CI/CD**: Re-enabled Windows testing in the end-to-end test workflow. Windows CI had been temporarily disabled but is now fully operational across all test suites

## 0.1.2

### Bug Fixes

- **Hook output fields**: Added missing hook output fields to match the TypeScript SDK, including `reason`, `continue_`, `suppressOutput`, and `stopReason`. The `decision` field now properly supports both `"approve"` and `"block"` values. Added `AsyncHookJSONOutput` type for deferred hook execution and proper typing for `hookSpecificOutput` with discriminated unions

## 0.1.1

### Features

- **Minimum Claude Code version check**: Added version validation to ensure Claude Code 2.0.0+ is installed. The SDK will display a warning if an older version is detected, helping prevent compatibility issues
- **Updated PermissionResult types**: Aligned permission result types with the latest control protocol for better type safety and compatibility

### Improvements

- **Model references**: Updated all examples and tests to use the simplified `claude-sonnet-4-5` model identifier instead of dated version strings

## 0.1.0

Introducing the Claude Agent SDK! The Claude Code SDK has been renamed to better reflect its capabilities for building AI agents across all domains, not just coding.

### Breaking Changes

#### Type Name Changes

- **ClaudeCodeOptions renamed to ClaudeAgentOptions**: The options type has been renamed to match the new SDK branding. Update all imports and type references:

  ```python
  # Before
  from claude_agent_sdk import query, ClaudeCodeOptions
  options = ClaudeCodeOptions(...)

  # After
  from claude_agent_sdk import query, ClaudeAgentOptions
  options = ClaudeAgentOptions(...)
  ```

#### System Prompt Changes

- **Merged prompt options**: The `custom_system_prompt` and `append_system_prompt` fields have been merged into a single `system_prompt` field for simpler configuration
- **No default system prompt**: The Claude Code system prompt is no longer included by default, giving you full control over agent behavior. To use the Claude Code system prompt, explicitly set:
  ```python
  system_prompt={"type": "preset", "preset": "claude_code"}
  ```

#### Settings Isolation

- **No filesystem settings by default** (until 0.1.53): Settings files (`settings.json`, `CLAUDE.md`), slash commands, and subagents are no longer loaded automatically. Since 0.1.53, filesystem settings load unless you opt out; use `setting_sources=[]` (0.1.60 or later)
- **Explicit settings control**: Use the new `setting_sources` field to specify which settings locations to load: `["user", "project", "local"]`
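
A configuration sketch that opts back in to the Claude Code system prompt and all three settings locations, assuming `claude-agent-sdk` 0.1.0 or later is installed.

```python
from claude_agent_sdk import ClaudeAgentOptions

options = ClaudeAgentOptions(
    # Use the Claude Code system prompt, which is no longer the default.
    system_prompt={"type": "preset", "preset": "claude_code"},
    # Load settings from all three locations explicitly.
    setting_sources=["user", "project", "local"],
)
```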

For full migration instructions, see our [migration guide](https://docs.claude.com/en/docs/claude-code/sdk/migration-guide).

### New Features

- **Programmatic subagents**: Subagents can now be defined inline in code using the `agents` option, enabling dynamic agent creation without filesystem dependencies. [Learn more](https://docs.claude.com/en/api/agent-sdk/subagents)
- **Session forking**: Resume sessions with the new `fork_session` option to branch conversations and explore different approaches from the same starting point. [Learn more](https://docs.claude.com/en/api/agent-sdk/sessions)
- **Granular settings control**: The `setting_sources` option gives you fine-grained control over which filesystem settings to load, improving isolation for CI/CD, testing, and production deployments

### Documentation

- Comprehensive documentation now available in the [API Guide](https://docs.claude.com/en/api/agent-sdk/overview)
- New guides for [Custom Tools](https://docs.claude.com/en/api/agent-sdk/custom-tools), [Permissions](https://docs.claude.com/en/api/agent-sdk/permissions), [Session Management](https://docs.claude.com/en/api/agent-sdk/sessions), and more
- Complete [Python API reference](https://docs.claude.com/en/api/agent-sdk/python)

## 0.0.22

- Introduce custom tools, implemented as in-process MCP servers.
- Introduce hooks.
- Update internal `Transport` class to lower-level interface.
- `ClaudeSDKClient` can no longer be run in different async contexts.

## 0.0.19

- Add `ClaudeCodeOptions.add_dirs` for `--add-dir`
- Fix ClaudeCodeSDK hanging when MCP servers log to Claude Code stderr

## 0.0.18

- Add `ClaudeCodeOptions.settings` for `--settings`

## 0.0.17

- Remove dependency on asyncio for Trio compatibility

## 0.0.16

- Introduce `ClaudeSDKClient` for bidirectional streaming conversations
- Support `Message` input, not just string prompts, in `query()`
- Raise an explicit error if the `cwd` does not exist

## 0.0.14

- Add safety limits to Claude Code CLI stderr reading
- Improve handling of output JSON messages split across multiple stream reads
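
One common way to handle messages split across reads is to hold back the incomplete tail until the rest arrives. A minimal sketch, assuming newline-delimited JSON; `JsonLineBuffer` is a hypothetical name and may differ from the SDK's approach.

```python
import json


class JsonLineBuffer:
    """Hypothetical buffer that reassembles newline-delimited JSON messages."""

    def __init__(self) -> None:
        self._tail = ""

    def feed(self, chunk: str) -> list:
        # Everything before the last newline is complete; keep the rest for later.
        *lines, self._tail = (self._tail + chunk).split("\n")
        return [json.loads(line) for line in lines if line.strip()]


buffer = JsonLineBuffer()
first = buffer.feed('{"id": 1}\n{"i')  # [{"id": 1}]
second = buffer.feed('d": 2}\n')  # [{"id": 2}]
```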

## 0.0.13

- Update MCP (Model Context Protocol) types to align with Claude Code expectations
- Fix multi-line buffering issue
- Rename `cost_usd` to `total_cost_usd` in API responses
- Fix handling of optional cost fields
