# Workflow

```bash
# Lint and style
# Check for issues and fix automatically
python -m ruff check src/ tests/ scripts/ --fix
python -m ruff format src/ tests/ scripts/

# Typecheck
python -m mypy src/ scripts/

# Run all tests
python -m pytest tests/

# Run a specific test file
python -m pytest tests/test_client.py
```

# Codebase Structure

- `src/claude_agent_sdk/` - Main package
  - `client.py` - ClaudeSDKClient for interactive sessions
  - `query.py` - One-shot query function
  - `types.py` - Type definitions
  - `_internal/` - Internal implementation details
    - `transport/subprocess_cli.py` - CLI subprocess management
    - `message_parser.py` - Message parsing logic

# Security hardening for GitHub Actions

Workflow jobs in this repository that call Claude run with three protections.
Keep them when you add or edit a workflow.

1. **Egress-firewall runner.** The job has `runs-on: ubuntu-24.04-firewall`,
   a GitHub-hosted runner that filters the job's outbound network traffic. Do
   not move a job that calls Claude to another runner.
2. **Network allow list.** `.github/egress-firewall.yaml` lists the hosts
   those jobs may reach, besides any that GitHub's firewall allows by default.
   Keep `mode: enforce`, which is what makes the firewall block the rest. Follow
   that file's header when you add a host.
3. **Auto permission mode.** Every step that runs the Claude Code action
   (`uses: anthropics/claude-code-action`, or a local action with a
   `claude_args` input) passes `--permission-mode auto` in `claude_args`. In
   this mode, a tool call that needs permission and is not covered by the
   allowed tools runs only if Claude Code's safety review approves it. Allow
   only the tools the job needs, and keep any `--disallowedTools` list a step
   already has. Use `claude-opus-4-6` or a newer model: on an older one, Claude
   Code falls back to its default permission mode.
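
Protections 1 and 3 can be sketched as a test on a single job. This is a minimal
illustration, not the repository's check. It assumes the workflow YAML is
already parsed into dicts, and the function names and the `@REF` action ref are
hypothetical.

```python
import shlex

FIREWALL_RUNNER = "ubuntu-24.04-firewall"
CLAUDE_ACTION = "anthropics/claude-code-action"


def runs_claude_action(step: dict) -> bool:
    """True for the Claude Code action or a local action given `claude_args`."""
    uses = step.get("uses", "")
    if uses.split("@")[0] == CLAUDE_ACTION:
        return True
    return uses.startswith("./") and "claude_args" in step.get("with", {})


def permission_modes(claude_args: str) -> list[str]:
    """Collect every value passed to --permission-mode."""
    tokens = shlex.split(claude_args)
    modes = []
    for i, token in enumerate(tokens):
        if token == "--permission-mode" and i + 1 < len(tokens):
            modes.append(tokens[i + 1])
        elif token.startswith("--permission-mode="):
            modes.append(token.split("=", 1)[1])
    return modes


def protection_problems(job: dict) -> list[str]:
    """Hypothetical helper: list violations of protections 1 and 3."""
    claude_steps = [s for s in job.get("steps", []) if runs_claude_action(s)]
    if not claude_steps:
        return []  # The job does not run the action, so there is nothing to check.
    problems = []
    if job.get("runs-on") != FIREWALL_RUNNER:
        problems.append("wrong runner")
    for step in claude_steps:
        modes = permission_modes(step.get("with", {}).get("claude_args", ""))
        # Require at least one mode flag, and require every one to be "auto".
        if set(modes) != {"auto"}:
            problems.append("missing auto mode")
    return problems


job = {
    "runs-on": FIREWALL_RUNNER,
    "steps": [
        {
            "uses": CLAUDE_ACTION + "@REF",  # Hypothetical placeholder ref.
            "with": {"claude_args": "--permission-mode auto"},
        }
    ],
}
print(protection_problems(job))  # prints []
```

Collecting every `--permission-mode` value means a second flag later in
`claude_args` cannot hide behind an earlier `auto`.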

The `publish` and `release` jobs in `build-and-publish.yml` hold the publishing
credentials (PyPI upload rights and the deploy key) and do not call Claude.
PyPI upload rights come from trusted publishing, which PyPI grants only to jobs
in the `production` environment, so keep jobs that call Claude out of that
environment. Claude writes the changelog in `generate-changelog.yml`, in a job
that runs after the upload to PyPI and holds none of those credentials. The
`release` job takes only `CHANGELOG.md` from it. The changelog job and `release`
both refuse that file unless it is a plain text file with no credential-like
strings in it. Keep it that way.
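
A rough sketch of that kind of gate on `CHANGELOG.md` follows. The function name,
the reading of "plain text" as a regular UTF-8 file without NUL bytes, and the
credential patterns are all assumptions, not the rules those jobs apply.

```python
import re
import tempfile
from pathlib import Path

# Assumed patterns, for illustration only; a real list would be broader.
CREDENTIAL_PATTERNS = [
    re.compile(r"-----BEGIN [A-Z ]*PRIVATE KEY-----"),
    re.compile(r"\bpypi-[A-Za-z0-9_-]{20,}"),
    re.compile(r"\bgh[pousr]_[A-Za-z0-9]{20,}"),
]


def changelog_is_acceptable(path: Path) -> bool:
    """Hypothetical gate: accept only plain text with no credential-like strings."""
    # Reject symlinks, which could point at a secret elsewhere on the runner.
    if path.is_symlink() or not path.is_file():
        return False
    data = path.read_bytes()
    if b"\0" in data:  # NUL bytes indicate binary content.
        return False
    try:
        text = data.decode("utf-8")
    except UnicodeDecodeError:
        return False
    return not any(pattern.search(text) for pattern in CREDENTIAL_PATTERNS)


with tempfile.TemporaryDirectory() as tmp:
    changelog = Path(tmp) / "CHANGELOG.md"
    changelog.write_text("# Changelog\n\n- Fix a typo\n", encoding="utf-8")
    print(changelog_is_acceptable(changelog))  # prints True
```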

Exception (listed with its reason in an exemption table in
`.github/scripts/check_workflow_hardening.py`): the `test-e2e` job in `test.yml`
runs on Linux, macOS and Windows. Its matrix uses `ubuntu-24.04-firewall` for
Linux. GitHub offers no such runner for macOS or Windows, so on those systems
the tests run through `.github/scripts/run-e2e-firewalled-macos.sh` and
`.github/scripts/run-e2e-firewalled-windows.ps1`. These scripts run the tests as
a separate non-administrator user whose outbound traffic the OS firewall limits
to the Claude API. Keep running them that way. The check verifies that the
matrix's only Linux entry is `ubuntu-24.04-firewall`, but it does not inspect
those steps, so keeping the two scripts in place is a manual job.
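
The matrix rule might look like the sketch below. It assumes the matrix key is
named `os` and that Linux runner labels start with `ubuntu`; the function name
and the macOS and Windows labels are hypothetical.

```python
FIREWALL_RUNNER = "ubuntu-24.04-firewall"


def matrix_linux_is_firewalled(matrix: dict) -> bool:
    """Hypothetical helper: the firewall runner must be the only Linux entry."""
    # Assumption: runner labels live under an `os` key.
    labels = list(matrix.get("os", []))
    # `include` entries can add runners, so count them too.
    labels += [entry["os"] for entry in matrix.get("include", []) if "os" in entry]
    # Assumption: every Linux label starts with "ubuntu".
    linux = {label for label in labels if label.startswith("ubuntu")}
    return linux == {FIREWALL_RUNNER}


# The macOS and Windows labels here are hypothetical.
matrix = {"os": [FIREWALL_RUNNER, "macos-latest", "windows-latest"]}
print(matrix_linux_is_firewalled(matrix))  # prints True
```

A test like this reads only the runner labels, which is why it cannot tell
whether the macOS and Windows steps still use the firewall scripts.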

`.github/workflows/workflow-hardening.yml` fails when a job that runs the Claude
Code action or mentions `ANTHROPIC_FEDERATION_RULE_ID` breaks protection 1 or 3.
It also fails when the allow list is missing, empty, not in `mode: enforce`, or
names a host with `*`. It cannot detect a job that calls Claude any other way, so
check new workflows by hand too. If a job cannot meet protection 1 or 3, add it with the
reason to the matching exemption table in
`.github/scripts/check_workflow_hardening.py`. A job in `EXEMPT_FROM_AUTO_MODE`
must set no permission mode at all. Do not skip or weaken the check.

Keep each workflow's `permissions:` block minimal, and never print tokens or
environment variables in workflow logs.
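
When reviewing a `run:` script for log leaks, a heuristic scan such as this one
can flag the common cases. The function name and patterns are hypothetical and
incomplete, so treat it as a review aid rather than a guarantee.

```python
import re

# Assumed patterns for shell lines that tend to leak values into logs.
LEAK_PATTERNS = [
    re.compile(r"^\s*printenv\b"),  # Prints one or all environment variables.
    re.compile(r"^\s*env\s*($|[|;&])"),  # Bare `env` prints the environment.
    re.compile(r"\bset\s+-[a-z]*x"),  # Tracing echoes expanded commands.
    re.compile(r"\becho\b.*(\$\{\{\s*secrets\.|\$\{?\w*TOKEN)"),  # Echoed secret.
]


def risky_lines(script: str) -> list[str]:
    """Hypothetical helper: return the script lines that match a leak pattern."""
    return [
        line.strip()
        for line in script.splitlines()
        if any(pattern.search(line) for pattern in LEAK_PATTERNS)
    ]


script = "set -euo pipefail\nenv | sort\npython -m pytest tests/\n"
print(risky_lines(script))  # prints ['env | sort']
```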
