# Claude Agent SDK for Python

Python SDK for Claude Agent. See the [Claude Agent SDK documentation](https://platform.claude.com/docs/en/agent-sdk/python) for more information.

## Installation

```bash
pip install claude-agent-sdk
```

**Prerequisites:**

- Python 3.10+

**Note:** The Claude Code CLI is bundled with the package, so no separate installation is required, and the SDK uses the bundled CLI by default. To use a system-wide installation or a specific version instead, you can:

- Install Claude Code separately: `curl -fsSL https://claude.ai/install.sh | bash`
- Specify a custom path: `ClaudeAgentOptions(cli_path="/path/to/claude")`
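
If you want a system-wide CLI when one exists and the bundled CLI otherwise, something like the following sketch could work. The `cli_kwargs` helper is hypothetical (not part of the SDK), and it assumes the system executable is named `claude` and is on your `PATH`.

```python
import shutil
from typing import Callable, Optional

def cli_kwargs(
    prefer_system: bool,
    which: Callable[[str], Optional[str]] = shutil.which,
) -> dict:
    """Hypothetical helper: extra keyword arguments for ClaudeAgentOptions."""
    if prefer_system:
        # Assumption: the system-wide executable is named "claude"
        path = which("claude")
        if path is not None:
            return {"cli_path": path}
    # Leaving cli_path unset keeps the default: the bundled CLI
    return {}
```

Pass the result along with `ClaudeAgentOptions(**cli_kwargs(prefer_system=True))`.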

## Quick Start

```python
import anyio
from claude_agent_sdk import query

async def main():
    async for message in query(prompt="What is 2 + 2?"):
        print(message)

anyio.run(main)
```

## Basic Usage: query()

`query()` is an async function for querying Claude Code. It returns an `AsyncIterator` of response messages. See [src/claude_agent_sdk/query.py](src/claude_agent_sdk/query.py).

```python
import anyio
from claude_agent_sdk import query, ClaudeAgentOptions, AssistantMessage, TextBlock

async def main():
    # Simple query: print only the text blocks of Claude's replies
    async for message in query(prompt="Hello Claude"):
        if isinstance(message, AssistantMessage):
            for block in message.content:
                if isinstance(block, TextBlock):
                    print(block.text)

    # With options: custom system prompt, limited to a single turn
    options = ClaudeAgentOptions(
        system_prompt="You are a helpful assistant",
        max_turns=1
    )

    async for message in query(prompt="Tell me a joke", options=options):
        print(message)

anyio.run(main)
```

### Using Tools

By default, Claude has access to the full [Claude Code toolset](https://code.claude.com/docs/en/settings#tools-available-to-claude) (Read, Write, Edit, Bash, and others). `allowed_tools` is a permission allowlist: listed tools are auto-approved, and unlisted tools fall through to `permission_mode` and `can_use_tool` for a decision. It does not remove tools from Claude's toolset. To block specific tools, use `disallowed_tools`. See the [permissions guide](https://platform.claude.com/docs/en/agent-sdk/permissions) for the full evaluation order.

```python
options = ClaudeAgentOptions(
    allowed_tools=["Read", "Write", "Bash"],  # auto-approve these tools
    permission_mode='acceptEdits'  # auto-accept file edits
)

async for message in query(
    prompt="Create a hello.py file",
    options=options
):
    # Process tool use and results
    pass
```
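
The difference between the two lists can be modeled roughly as follows. This is a simplified sketch, not the SDK's permission logic: `first_pass` and its return labels are hypothetical, and it assumes `disallowed_tools` wins when a tool appears in both lists. The permissions guide has the authoritative order.

```python
def first_pass(tool: str, allowed_tools: list, disallowed_tools: list) -> str:
    """Hypothetical, simplified model of how the two tool lists are consulted."""
    # Assumption: a block takes precedence over an approval
    if tool in disallowed_tools:
        return "deny"
    if tool in allowed_tools:
        return "allow"  # auto-approved, no prompt
    # Unlisted tools stay available; permission_mode and can_use_tool decide
    return "defer"

allowed = ["Read", "Write"]
disallowed = ["Bash"]

print(first_pass("Read", allowed, disallowed))  # allow
print(first_pass("Bash", allowed, disallowed))  # deny
print(first_pass("Edit", allowed, disallowed))  # defer
```

Note that `Edit` is deferred rather than denied: leaving a tool out of `allowed_tools` does not block it.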

### Working Directory

```python
from pathlib import Path

options = ClaudeAgentOptions(
    cwd="/path/to/project"  # or Path("/path/to/project")
)
```

### System Prompt

By default, Claude Code builds the system prompt on a session's first request, records it, and reuses it on every later request, including after you resume the session. A changed custom prompt, or changed `append` text on the `claude_code` preset, then has no effect until the session is compacted or you start a new session. To rebuild the prompt on every request instead, for example while you iterate on its wording, set `snapshot` to `False` in the `{"type": "preset", ...}` or `{"type": "custom", ...}` dict:

```python
from claude_agent_sdk import ClaudeAgentOptions

options = ClaudeAgentOptions(
    system_prompt={"type": "custom", "prompt": "You are a release bot.", "snapshot": False}
)
```

The `snapshot` option requires Claude Code CLI 2.1.257 or later. Before 2.1.265, a session with `append` text or a custom prompt recorded the prompt only when `snapshot` was `True`. See [Modifying system prompts](https://code.claude.com/docs/en/agent-sdk/modifying-system-prompts#change-the-prompt-of-an-existing-session) for details.
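
For the preset form, a minimal sketch that also guards against an older CLI might look like this. The `preset_prompt` helper is hypothetical; it assumes the preset name goes under a `"preset"` key and that you already have the CLI version as a plain `major.minor.patch` string.

```python
MIN_SNAPSHOT_CLI = (2, 1, 257)  # earliest CLI version that supports snapshot

def preset_prompt(append: str, cli_version: str) -> dict:
    """Hypothetical helper: a preset system prompt rebuilt on every request."""
    # Assumption: cli_version is purely numeric, e.g. "2.1.265".
    # Integer tuples compare correctly where strings would not ("2.1.30" vs "2.1.257").
    parsed = tuple(int(part) for part in cli_version.split("."))
    if parsed < MIN_SNAPSHOT_CLI:
        raise ValueError(f"snapshot needs CLI 2.1.257 or later, got {cli_version}")
    return {
        "type": "preset",
        "preset": "claude_code",  # assumption: the key that names the preset
        "append": append,
        "snapshot": False,
    }
```

Use it as `ClaudeAgentOptions(system_prompt=preset_prompt("Keep answers short.", "2.1.265"))`.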

## ClaudeSDKClient

`ClaudeSDKClient` supports bidirectional, interactive conversations with Claude
Code. See [src/claude_agent_sdk/client.py](src/claude_agent_sdk/client.py).

Unlike `query()`, `ClaudeSDKClient` supports **custom tools** and **hooks**, both of which can be defined as Python functions.

### Custom Tools (as In-Process SDK MCP Servers)

A **custom tool** is a Python function that you offer to Claude, which Claude can then invoke as needed.

Custom tools are implemented as in-process MCP servers that run directly within your Python application, eliminating the separate processes that regular MCP servers require.

For an end-to-end example, see [MCP Calculator](examples/mcp_calculator.py).

#### Creating a Simple Tool

```python
import anyio
from claude_agent_sdk import tool, create_sdk_mcp_server, ClaudeAgentOptions, ClaudeSDKClient

# Define a tool using the @tool decorator: name, description, input schema
@tool("greet", "Greet a user", {"name": str})
async def greet_user(args):
    return {
        "content": [
            {"type": "text", "text": f"Hello, {args['name']}!"}
        ]
    }

# Create an SDK MCP server
server = create_sdk_mcp_server(
    name="my-tools",
    version="1.0.0",
    tools=[greet_user]
)

# Use it with Claude. allowed_tools pre-approves the tool so it runs
# without a permission prompt; it does not control tool availability.
options = ClaudeAgentOptions(
    mcp_servers={"tools": server},
    allowed_tools=["mcp__tools__greet"]
)

async def main():
    async with ClaudeSDKClient(options=options) as client:
        await client.query("Greet Alice")

        # Print each message in the response
        async for msg in client.receive_response():
            print(msg)

anyio.run(main)
```
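
In that example the server is created with `name="my-tools"`, yet the approved name is `mcp__tools__greet`: the middle part matches the key in `mcp_servers`. Assuming this `mcp__<server key>__<tool name>` pattern holds generally, a small hypothetical helper can build the names so they stay in sync.

```python
def mcp_tool_names(server_key: str, tool_names: list) -> list:
    """Hypothetical helper: names to list in allowed_tools for one MCP server."""
    # Assumption: the prefix uses the mcp_servers dict key, not the server's name=
    return [f"mcp__{server_key}__{name}" for name in tool_names]

print(mcp_tool_names("tools", ["greet"]))  # ['mcp__tools__greet']
```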

#### Benefits Over External MCP Servers

- **No subprocess management** - Runs in the same process as your application
- **Better performance** - No IPC overhead for tool calls
- **Simpler deployment** - One Python process instead of several
- **Easier debugging** - All code runs in the same process
- **Type safety** - Direct Python function calls with type hints

#### Migration from External Servers

```python
from claude_agent_sdk import ClaudeAgentOptions, create_sdk_mcp_server

# BEFORE: External MCP server (separate process)
options = ClaudeAgentOptions(
    mcp_servers={
        "calculator": {
            "type": "stdio",
            "command": "python",
            "args": ["-m", "calculator_server"]
        }
    }
)

# AFTER: SDK MCP server (in-process)
from my_tools import add, subtract  # Your functions, defined with @tool

calculator = create_sdk_mcp_server(
    name="calculator",
    tools=[add, subtract]
)

options = ClaudeAgentOptions(
    mcp_servers={"calculator": calculator}
)
```
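
The logic behind `add` and `subtract` could be written as plain async handlers that return the same content shape as the `greet` tool. This is a sketch: the handler names, the `text_result` helper, and the `a` and `b` argument names are all assumptions.

```python
import asyncio

def text_result(text: str) -> dict:
    """Hypothetical helper: wrap text in the content shape a tool returns."""
    return {"content": [{"type": "text", "text": text}]}

# Hypothetical handlers; "a" and "b" are assumed argument names
async def add_handler(args: dict) -> dict:
    return text_result(str(args["a"] + args["b"]))

async def subtract_handler(args: dict) -> dict:
    return text_result(str(args["a"] - args["b"]))

# Undecorated handlers can be called directly, without starting Claude
result = asyncio.run(add_handler({"a": 2, "b": 3}))
print(result["content"][0]["text"])  # 5
```

To expose a handler, apply the decorator as a function in `my_tools.py`, for example `add = tool("add", "Add two numbers", {"a": float, "b": float})(add_handler)`.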

#### Mixed Server Support

You can use both SDK and external MCP servers together:

```python
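from claude_agent_sdk import ClaudeAgentOptions, create_sdk_mcp_server
from my_tools import add, subtract  # Your functions, defined with @tool

sdk_server = create_sdk_mcp_server(name="internal", tools=[add, subtract])

options = ClaudeAgentOptions(
    mcp_servers={
        "internal": sdk_server,      # In-process SDK server
        "external": {                # External subprocess server
            "type": "stdio",
            "command": "external-server"
        }
    }
)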
```

### Hooks

A **hook** is a Python function that the Claude Code _application_ (_not_ Claude) invokes at specific points of the Claude agent loop. Hooks can provide deterministic processing and automated feedback for Claude. Read more in [Intercept and control agent behavior with hooks](https://platform.claude.com/docs/en/agent-sdk/hooks).

For more examples, see [examples/hooks.py](examples/hooks.py).

#### Example

```python
import anyio
from claude_agent_sdk import ClaudeAgentOptions, ClaudeSDKClient, HookMatcher

# Deny any Bash command that contains a blocked pattern
async def check_bash_command(input_data, tool_use_id, context):
    tool_name = input_data["tool_name"]
    tool_input = input_data["tool_input"]
    if tool_name != "Bash":
        return {}
    command = tool_input.get("command", "")
    block_patterns = ["foo.sh"]
    for pattern in block_patterns:
        if pattern in command:
            return {
                "hookSpecificOutput": {
                    "hookEventName": "PreToolUse",
                    "permissionDecision": "deny",
                    "permissionDecisionReason": f"Command contains invalid pattern: {pattern}",
                }
            }
    # An empty result means the hook makes no decision
    return {}

# Run the hook before every Bash tool call
options = ClaudeAgentOptions(
    allowed_tools=["Bash"],
    hooks={
        "PreToolUse": [
            HookMatcher(matcher="Bash", hooks=[check_bash_command]),
        ],
    }
)

async def main():
    async with ClaudeSDKClient(options=options) as client:
        # Test 1: Command with forbidden pattern (will be blocked)
        await client.query("Run the bash command: ./foo.sh --help")
        async for msg in client.receive_response():
            print(msg)

        print("\n" + "=" * 50 + "\n")

        # Test 2: Safe command that should work
        await client.query("Run the bash command: echo 'Hello from hooks example!'")
        async for msg in client.receive_response():
            print(msg)

anyio.run(main)
```
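
Because a hook is an ordinary async function, you can parameterize it and check it without starting a session. A minimal sketch, assuming a hypothetical `make_bash_guard` factory and a hand-built event containing only the two keys the hook reads:

```python
import asyncio

def make_bash_guard(block_patterns: list):
    """Hypothetical factory: build a PreToolUse hook for the given patterns."""
    async def guard(input_data, tool_use_id, context):
        if input_data["tool_name"] != "Bash":
            return {}
        command = input_data["tool_input"].get("command", "")
        for pattern in block_patterns:
            if pattern in command:
                return {
                    "hookSpecificOutput": {
                        "hookEventName": "PreToolUse",
                        "permissionDecision": "deny",
                        "permissionDecisionReason": f"Blocked pattern: {pattern}",
                    }
                }
        return {}
    return guard

guard = make_bash_guard(["foo.sh", "rm -rf"])

# Assumption: a hand-built event; real events may carry more fields
event = {"tool_name": "Bash", "tool_input": {"command": "./foo.sh --help"}}
result = asyncio.run(guard(event, None, None))
print(result["hookSpecificOutput"]["permissionDecision"])  # deny
```

Substring matching is easy to sidestep (`rm -fr` does not contain `rm -rf`), so treat this as a guardrail rather than a security boundary.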

## Types

See [src/claude_agent_sdk/types.py](src/claude_agent_sdk/types.py) for complete type definitions:

- `ClaudeAgentOptions` - Configuration options
- `AssistantMessage`, `UserMessage`, `SystemMessage`, `ResultMessage` - Message types
- `TextBlock`, `ToolUseBlock`, `ToolResultBlock` - Content blocks
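
Messages contain content blocks, so a typical consumer checks the message type first and the block type second. The sketch below uses minimal stand-in dataclasses so it runs without the SDK; they keep only a few fields (the `name` field on `ToolUseBlock` is an assumption), and `summarize` is a hypothetical helper. In real code, import the types from `claude_agent_sdk`.

```python
from dataclasses import dataclass

# Stand-ins for the SDK types, reduced to the fields used here
@dataclass
class TextBlock:
    text: str

@dataclass
class ToolUseBlock:
    name: str  # assumption: the tool's name

@dataclass
class AssistantMessage:
    content: list

def summarize(messages: list) -> list:
    """Hypothetical helper: one line per text or tool-use block from Claude."""
    lines = []
    for message in messages:
        if not isinstance(message, AssistantMessage):
            continue  # skip every other message type
        for block in message.content:
            if isinstance(block, TextBlock):
                lines.append(block.text)
            elif isinstance(block, ToolUseBlock):
                lines.append(f"[tool: {block.name}]")
    return lines

demo = [AssistantMessage([TextBlock("Reading the file"), ToolUseBlock("Read")])]
print(summarize(demo))  # ['Reading the file', '[tool: Read]']
```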

## Error Handling

```python
import anyio
from claude_agent_sdk import (
    query,
    ClaudeSDKError,      # Base error
    CLINotFoundError,    # Claude Code not installed
    CLIConnectionError,  # Connection issues
    ProcessError,        # Process failed
    ResultError,         # Run ended with an error result (subclass of ProcessError)
    CLIJSONDecodeError,  # JSON parsing issues
)

async def main():
    try:
        async for message in query(prompt="Hello"):
            pass
    except CLINotFoundError:
        print("Please install Claude Code")
    except ResultError as e:
        # The CLI reported a terminal error result (also yielded as the final
        # ResultMessage) and exited. Structured fields are on the exception.
        print(f"Run failed: {e.subtype=} {e.terminal_reason=} {e.api_error_status=}")
        print(e.result or e.errors)
    except ProcessError as e:
        print(f"Process failed with exit code: {e.exit_code}")
    except CLIJSONDecodeError as e:
        print(f"Failed to parse response: {e}")

anyio.run(main)
```

See [src/claude_agent_sdk/\_errors.py](src/claude_agent_sdk/_errors.py) for all error types.
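
Since `ResultError` subclasses `ProcessError` and Python uses the first matching `except` clause, the order of the handlers matters. This sketch uses empty stand-in classes that mirror only that inheritance; both `classify_*` functions are hypothetical.

```python
# Stand-ins that mirror only the subclass relationship
class ProcessError(Exception):
    pass

class ResultError(ProcessError):
    pass

def classify_specific_first(error: Exception) -> str:
    """Hypothetical: the subclass handler comes first, so both are reachable."""
    try:
        raise error
    except ResultError:
        return "result"
    except ProcessError:
        return "process"

def classify_base_first(error: Exception) -> str:
    """Hypothetical: the base handler shadows the subclass handler."""
    try:
        raise error
    except ProcessError:
        return "process"
    except ResultError:
        return "result"  # never reached

print(classify_specific_first(ResultError()))  # result
print(classify_base_first(ResultError()))      # process
```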

## Available Tools

See the [Claude Code documentation](https://code.claude.com/docs/en/settings#tools-available-to-claude) for a complete list of available tools.

## Examples

See [examples/quick_start.py](examples/quick_start.py) for a complete working example.

See [examples/streaming_mode.py](examples/streaming_mode.py) for comprehensive `ClaudeSDKClient` examples. You can also run interactive examples in IPython from [examples/streaming_mode_ipython.py](examples/streaming_mode_ipython.py).

## Migrating from Claude Code SDK

If you're upgrading from the Claude Code SDK (versions < 0.1.0), see [CHANGELOG.md](CHANGELOG.md#010) for details on breaking changes and new features, including:

- `ClaudeCodeOptions` → `ClaudeAgentOptions` rename
- Merged system prompt configuration
- Explicit settings control
- New programmatic subagents and session forking features
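
The class rename is mechanical enough to script. A rough sketch, assuming the old import package was named `claude_code_sdk`; `migrate_source` is a hypothetical helper that handles only these identifiers, so the prompt and settings changes still need a manual review.

```python
import re

RENAMES = {
    "ClaudeCodeOptions": "ClaudeAgentOptions",
    "claude_code_sdk": "claude_agent_sdk",  # assumption: old import package name
}

# Word boundaries keep longer identifiers such as MyClaudeCodeOptions unchanged
PATTERN = re.compile(r"\b(" + "|".join(map(re.escape, RENAMES)) + r")\b")

def migrate_source(text: str) -> str:
    """Hypothetical helper: apply the renames to a string of source code."""
    return PATTERN.sub(lambda match: RENAMES[match.group(1)], text)

print(migrate_source("from claude_code_sdk import ClaudeCodeOptions"))
# from claude_agent_sdk import ClaudeAgentOptions
```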

## Development

If you're contributing to this project, run the initial setup script to install git hooks:

```bash
./scripts/initial-setup.sh
```

This installs a pre-push hook that runs lint checks before pushing, matching the CI workflow. To skip the hook temporarily, use `git push --no-verify`.

### Building Wheels Locally

To build wheels with the bundled Claude Code CLI:

```bash
# Install build dependencies
pip install build twine

# Build wheel with bundled CLI
python scripts/build_wheel.py

# Build with specific version
python scripts/build_wheel.py --version 0.1.4

# Build with specific CLI version
python scripts/build_wheel.py --cli-version 2.0.0

# Clean bundled CLI after building
python scripts/build_wheel.py --clean

# Skip CLI download (use existing)
python scripts/build_wheel.py --skip-download
```

The build script:

1. Downloads the Claude Code CLI for your platform
2. Bundles it in the wheel
3. Builds both wheel and source distribution
4. Checks the package with twine

Run `python scripts/build_wheel.py --help` for all options.
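
A wheel is a zip archive, so one quick way to check that the CLI was bundled is to list the largest files inside it. This sketch assumes the build writes wheels to `dist/` and that the bundled CLI is among the largest entries; `largest_entries` is a hypothetical helper.

```python
import zipfile
from pathlib import Path

def largest_entries(wheel, count: int = 3) -> list:
    """Hypothetical helper: (name, uncompressed size) of the biggest entries."""
    with zipfile.ZipFile(wheel) as archive:
        infos = sorted(archive.infolist(), key=lambda info: info.file_size, reverse=True)
        return [(info.filename, info.file_size) for info in infos[:count]]

if __name__ == "__main__":
    dist = Path("dist")  # assumption: the build output directory
    if dist.is_dir():
        for wheel_path in sorted(dist.glob("*.whl")):
            print(wheel_path.name, largest_entries(wheel_path))
```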

### Release Workflow

The package is published to PyPI via the GitHub Actions workflow in `.github/workflows/publish.yml`. To create a new release:

1. **Trigger the workflow** manually from the Actions tab with two inputs:
   - `version`: The package version to publish (e.g., `0.1.5`)
   - `claude_code_version`: The Claude Code CLI version to bundle (e.g., `2.0.0` or `latest`)

2. **The workflow will**:
   - Build platform-specific wheels for macOS, Linux, and Windows
   - Bundle the specified Claude Code CLI version in each wheel
   - Build a source distribution
   - Publish all artifacts to PyPI
   - Create a release branch with version updates
   - Open a PR to main with:
     - Updated `pyproject.toml` version
     - Updated `src/claude_agent_sdk/_version.py`
     - Updated `src/claude_agent_sdk/_cli_version.py` with bundled CLI version
     - Auto-generated `CHANGELOG.md` entry

3. **Review and merge** the release PR to update main with the new version information

The workflow tracks the package version and the bundled CLI version separately, so you can release a new package version with an updated CLI without any code changes.
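
When reviewing the release PR, a small check can confirm that the two files holding the package version agree. A sketch, assuming `pyproject.toml` has a `version = "..."` line and `_version.py` has a `__version__ = "..."` line; both functions are hypothetical.

```python
import re

def find_version(key: str, text: str) -> str:
    """Hypothetical helper: read a `key = "x.y.z"` assignment at the start of a line."""
    match = re.search(rf'^{re.escape(key)}\s*=\s*"([^"]+)"', text, re.MULTILINE)
    if match is None:
        raise ValueError(f"no {key} assignment found")
    return match.group(1)

def versions_match(pyproject_text: str, version_py_text: str) -> bool:
    # Assumption: these are the assignment names used in the two files
    return find_version("version", pyproject_text) == find_version("__version__", version_py_text)

pyproject = '[project]\nname = "claude-agent-sdk"\nversion = "0.1.5"\n'
version_py = '__version__ = "0.1.5"\n'
print(versions_match(pyproject, version_py))  # True
```

On a checkout of the release branch, pass in the contents of `pyproject.toml` and `src/claude_agent_sdk/_version.py` instead of the inline strings.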

## License and terms

Use of this SDK is governed by Anthropic's [Commercial Terms of Service](https://www.anthropic.com/legal/commercial-terms), including when you use it to power products and services that you make available to your own customers and end users, except to the extent a specific component or dependency is covered by a different license as indicated in that component's LICENSE file.
