# Releasing

There are two ways to release the SDK: **automatic** (triggered by a CLI version bump) and **manual** (triggered from the GitHub Actions UI).

Both flows call the same reusable `build-and-publish.yml` workflow, which builds platform-specific wheels for five targets, publishes to PyPI, updates the version files, generates a changelog entry using Claude, pushes to `main`, and creates a git tag and a GitHub Release.

**Wheel targets:**

| Runner | Platform tag |
|---|---|
| `ubuntu-latest` | `manylinux_2_17_x86_64` |
| `ubuntu-24.04-arm` | `manylinux_2_17_aarch64` |
| `macos-latest` | `macosx_11_0_arm64` |
| `macos-15-intel` | `macosx_11_0_x86_64` |
| `windows-latest` | `win_amd64` |

PRs that touch the build scripts, `pyproject.toml`, or the publish workflow trigger `build-wheel-check.yml`, which dry-runs the full build matrix and verifies each wheel contains the bundled CLI before merge.
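
A wheel is a zip archive, so checking for the bundled CLI amounts to looking for one archive member. Here is a minimal sketch, assuming the binary lives under `claude_agent_sdk/_bundled/` and is named `claude` or `claude.exe`. That path, those names, and `wheel_has_cli` are hypothetical; `build-wheel-check.yml` defines the real check.

```python
import zipfile
from pathlib import Path

# Assumption: hypothetical paths of the bundled CLI inside the wheel.
CLI_MEMBERS = {
    "claude_agent_sdk/_bundled/claude",
    "claude_agent_sdk/_bundled/claude.exe",
}


def wheel_has_cli(wheel: Path) -> bool:
    """Hypothetical helper: True if the wheel holds a non-empty CLI binary."""
    with zipfile.ZipFile(wheel) as archive:
        return any(
            info.filename in CLI_MEMBERS and info.file_size > 0
            for info in archive.infolist()
        )
```

Requiring a non-zero size also catches a download that left an empty file behind.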

PyPI rejects any file over this project's per-file limit of 250 MiB (raised from the default 100 MiB in [pypi/support#12263](https://github.com/pypi/support/issues/12263)). A wheel over that limit does not block the release: the publish job leaves it out, shows a warning on the run, and publishes the sdist and the other wheels. On the platform whose wheel was left out, `pip install` falls back to the sdist, which has no bundled CLI, so the SDK there uses a separately installed Claude Code. The oversized wheel stays in the run's build artifacts. The release still fails if the sdist is over the limit, or if every wheel is.
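
The per-file rule can be sketched as a filter with two failure cases. The function `select_uploads` and the file names and sizes below are hypothetical, and the sketch assumes the sdist ends in `.tar.gz`; the publish job may implement this differently.

```python
MIB = 1024**2
MAX_FILE_BYTES = 250 * MIB  # Per-file limit for this project


def select_uploads(sizes: dict[str, int]) -> tuple[list[str], list[str]]:
    """Hypothetical helper: split files into (upload, skipped) by size."""
    upload = [name for name, size in sizes.items() if size <= MAX_FILE_BYTES]
    skipped = [name for name, size in sizes.items() if size > MAX_FILE_BYTES]

    # An oversized sdist fails the release (assumes a .tar.gz sdist).
    if any(name.endswith(".tar.gz") for name in skipped):
        raise RuntimeError("sdist is over the per-file limit")
    # So does having no wheel left to publish.
    if not any(name.endswith(".whl") for name in upload):
        raise RuntimeError("every wheel is over the per-file limit")
    return upload, skipped


# Made-up names and sizes: only the oversized wheel is skipped.
upload, skipped = select_uploads(
    {"sdk.tar.gz": 1 * MIB, "linux.whl": 200 * MIB, "windows.whl": 260 * MIB}
)
print(skipped)  # ['windows.whl']
```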

PyPI also caps this project's total size at 150 GiB (raised from 50 GiB in [pypi/support#12262](https://github.com/pypi/support/issues/12262)). Before uploading anything, the publish job refuses a release that would take the project past 95% of that cap (142.5 GiB).
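
As a rough sketch of the arithmetic, the guard compares the current project size plus the new release against 95% of the cap. The helper `release_fits` and the sizes below are hypothetical, and how the job obtains the current project size is not shown.

```python
GIB = 1024**3
PROJECT_CAP_BYTES = 150 * GIB
THRESHOLD_PERCENT = 95


def release_fits(current_bytes: int, release_bytes: int) -> bool:
    """Hypothetical helper: True if the project stays at or under 95% of the cap."""
    # Integer comparison avoids floating-point rounding at the boundary.
    total = current_bytes + release_bytes
    return total * 100 <= PROJECT_CAP_BYTES * THRESHOLD_PERCENT


# Made-up sizes on either side of the 142.5 GiB threshold.
print(release_fits(140 * GIB, 1 * GIB))  # True
print(release_fits(142 * GIB, 1 * GIB))  # False
```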

## Versioning

The project tracks two separate version numbers:

- **SDK version**: in `pyproject.toml` and `src/claude_agent_sdk/_version.py`
- **Bundled CLI version**: in `src/claude_agent_sdk/_cli_version.py`

Both follow semver (`MAJOR.MINOR.PATCH`). Git tags use the format `vX.Y.Z`.
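
The sketch below reads both numbers and derives the git tag from the SDK version. It assumes each file holds a single assignment such as `__version__ = "X.Y.Z"`; that layout and the helper names are assumptions, not the project's own tooling.

```python
import re
from pathlib import Path

# Assumption: each file contains a line like __some_name__ = "X.Y.Z".
VERSION_LINE = re.compile(
    r'^__\w+__\s*=\s*"([0-9]+\.[0-9]+\.[0-9]+)"', re.MULTILINE
)


def read_version(path: Path) -> str:
    """Hypothetical helper: return the X.Y.Z string assigned in a version file."""
    match = VERSION_LINE.search(path.read_text())
    if match is None:
        raise ValueError(f"no version found in {path}")
    return match.group(1)


def release_info(package_dir: Path) -> dict[str, str]:
    """Hypothetical helper: collect both versions and the vX.Y.Z tag."""
    sdk = read_version(package_dir / "_version.py")
    cli = read_version(package_dir / "_cli_version.py")
    return {"sdk": sdk, "cli": cli, "tag": f"v{sdk}"}
```

From the repository root, the call would be `release_info(Path("src/claude_agent_sdk"))`.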

## Automatic Release (CLI Version Bump)

This is the most common release path. Every CLI version bump automatically produces a new SDK patch release.

**Flow:**

1. A commit with message `chore: bump bundled CLI version to X.Y.Z` is pushed to `main`, updating `_cli_version.py`.
2. The `Test` workflow runs on that push.
3. When `Test` succeeds, `auto-release.yml` fires via `workflow_run`.
4. It verifies that the triggering commit message matches the format in step 1 and that `_cli_version.py` changed.
5. It reads the current SDK version from `_version.py` and increments the patch number (e.g., `0.1.24` → `0.1.25`).
6. It calls `build-and-publish.yml`, which builds, publishes, pushes, tags, and creates a GitHub Release.
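
Steps 4 and 5 can be sketched as a single decision function. This is a minimal illustration; `next_auto_version` and its parameters are hypothetical, and `auto-release.yml` holds the actual logic.

```python
import re
from typing import Optional

BUMP_MESSAGE = re.compile(
    r"chore: bump bundled CLI version to [0-9]+\.[0-9]+\.[0-9]+"
)
CLI_VERSION_FILE = "src/claude_agent_sdk/_cli_version.py"


def next_auto_version(
    message: str, changed_files: list[str], current: str
) -> Optional[str]:
    """Hypothetical helper: next SDK version, or None if no release is due."""
    if not BUMP_MESSAGE.fullmatch(message) or CLI_VERSION_FILE not in changed_files:
        return None
    # Increment the patch number and keep major and minor unchanged.
    major, minor, patch = (int(part) for part in current.split("."))
    return f"{major}.{minor}.{patch + 1}"


message = "chore: bump bundled CLI version to 2.1.25"
print(next_auto_version(message, [CLI_VERSION_FILE], "0.1.24"))  # 0.1.25
```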

**Typical commit log after an auto-release:**

```
ccdf20a chore: bump bundled CLI version to 2.1.25
baf9bc3 chore: release v0.1.25
```

## Manual Release

Use this when you need to release a specific version number (e.g., for a minor or major bump, or for changes unrelated to a CLI bump).

**Flow:**

1. Go to [**Actions → Publish to PyPI**](https://github.com/anthropics/claude-agent-sdk-python/actions/workflows/publish.yml) and click **Run workflow**.
2. Enter the desired version (e.g., `0.2.0`, with no leading `v`).
3. The workflow runs the full test suite (Python 3.10–3.13) and lint checks.
4. On success, it calls `build-and-publish.yml`, which checks the version, then builds, publishes, pushes, tags, and creates a GitHub Release.
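
Before starting the workflow, the version input can be sanity-checked locally along these lines. The `X.Y.Z` format without a leading `v` comes from the steps above; the name `check_manual_version` is hypothetical, and the check in `build-and-publish.yml` may differ.

```python
import re

# MAJOR.MINOR.PATCH with no prefix and no leading zeros.
SEMVER = re.compile(r"(0|[1-9][0-9]*)\.(0|[1-9][0-9]*)\.(0|[1-9][0-9]*)")


def parse(version: str) -> tuple[int, ...]:
    """Hypothetical helper: turn X.Y.Z into a tuple of integers."""
    match = SEMVER.fullmatch(version)
    if match is None:
        raise ValueError(f"expected X.Y.Z with no leading 'v', got {version!r}")
    return tuple(int(part) for part in match.groups())


def check_manual_version(requested: str) -> str:
    """Hypothetical helper: return the requested version if it looks valid."""
    parse(requested)
    return requested


print(check_manual_version("0.2.0"))  # 0.2.0
```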

## Scripts

All release-related scripts live in `scripts/`:

| Script | Purpose |
|---|---|
| `update_version.py` | Updates SDK version in `pyproject.toml` and `_version.py` |
| `update_cli_version.py` | Updates CLI version in `_cli_version.py` |
| `build_wheel.py` | Downloads the CLI binary, builds the wheel, retags with platform-specific tags |
| `download_cli.py` | Downloads the Claude Code CLI binary for the current platform |
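
To show what keeping the two SDK version files in sync involves, here is a sketch of the kind of edit `update_version.py` makes. It assumes the first `version = "..."` line in `pyproject.toml` is the project version and that `_version.py` assigns `__version__`; both helpers are hypothetical and are not the script's actual code.

```python
import re
from pathlib import Path


def set_version(text: str, key: str, version: str) -> str:
    """Hypothetical helper: rewrite the first `key = "..."` line in text."""
    pattern = re.compile(rf'^({re.escape(key)}\s*=\s*)"[^"]*"', re.MULTILINE)
    updated, count = pattern.subn(
        lambda match: f'{match.group(1)}"{version}"', text, count=1
    )
    if count == 0:
        raise ValueError(f"no {key} assignment found")
    return updated


def update_sdk_version(root: Path, version: str) -> None:
    """Hypothetical helper: write the same version into both files."""
    # Assumption: these key names match what the two files use.
    targets = {
        root / "pyproject.toml": "version",
        root / "src/claude_agent_sdk/_version.py": "__version__",
    }
    # Compute both edits first so a missing key leaves both files untouched.
    edits = {p: set_version(p.read_text(), k, version) for p, k in targets.items()}
    for path, text in edits.items():
        path.write_text(text)
```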

## Required Secrets

| Secret | Used For |
|---|---|
| `ANTHROPIC_API_KEY` | Changelog generation and e2e tests |
| `DEPLOY_KEY` | SSH key for direct pushes to `main` |

Publishing to PyPI needs no secret: it uses PyPI trusted publishing. The
`claude-agent-sdk` project on PyPI trusts `build-and-publish.yml`, the reusable
workflow whose `publish` job does the upload, in the `production` environment.
PyPI checks the workflow that runs the upload job, not the one that called it,
so `publish.yml` and `auto-release.yml` need no entry of their own. Renaming
`build-and-publish.yml`, or moving the upload to another workflow or out of the
`production` environment, requires a matching update to the trusted publisher
settings on PyPI.
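
A simplified model shows why the calling workflow does not matter. It assumes the match uses the GitHub OIDC token's `job_workflow_ref` claim (the workflow that runs the job) and `environment` claim, and ignores `workflow_ref` (the caller). `is_trusted` and the sample claims are hypothetical; PyPI's real verification also checks the token signature and other claims.

```python
WORKFLOWS = "anthropics/claude-agent-sdk-python/.github/workflows"
TRUSTED_WORKFLOW = f"{WORKFLOWS}/build-and-publish.yml"
TRUSTED_ENVIRONMENT = "production"


def is_trusted(claims: dict[str, str]) -> bool:
    """Hypothetical model of the workflow and environment match."""
    # Assumption: the part before "@" identifies the workflow running the job.
    job_workflow = claims["job_workflow_ref"].partition("@")[0]
    return (
        job_workflow == TRUSTED_WORKFLOW
        and claims.get("environment") == TRUSTED_ENVIRONMENT
    )


# Either caller passes, because the upload job runs in the trusted workflow.
for caller in ("publish.yml", "auto-release.yml"):
    claims = {
        "workflow_ref": f"{WORKFLOWS}/{caller}@refs/heads/main",
        "job_workflow_ref": f"{TRUSTED_WORKFLOW}@refs/heads/main",
        "environment": "production",
    }
    print(caller, is_trusted(claims))
```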
